---
title: Start building with Claude
url: https://platform.claude.com/docs/en/home
description: Build with Claude models through the Messages API or Claude Managed Agents.
---

<HomePage>
  # Start building with Claude

  Claude Platform gives you programmatic access to the same Claude models used in claude.ai and Claude Code.

  <HomeQuickChip primary icon="Play" href="https://platform.claude.com/docs/en/get-started">
    Quickstart
  </HomeQuickChip>

  <HomeQuickChip icon="Key" href="https://platform.claude.com/keys/api-keys">
    Get API key
  </HomeQuickChip>

  <HomePrompt icon="Agent" title="Automate work" short="Automate" project="/claude-api in this project, add an agent that triages our support queue nightly. Ask me what you need to know first." fresh="/claude-api build an agent that triages our support queue nightly. Start a new project for it." explain="Explain how I’d use the Claude API to build an agent that triages our support queue nightly" />

  <HomePrompt icon="Chat" title="Build chat tools" short="Chat" project="/claude-api in this project, add a support chatbot over our help-center docs. Ask me what you need to know first." fresh="/claude-api build a support chatbot over our help-center docs. Start a new project for it." explain="Explain how I’d use the Claude API to build a support chatbot over our help-center docs" />

  <HomePrompt icon="CodeBrackets" title="Extract data" short="Extract" project="/claude-api in this project, add a service that turns uploaded invoices into structured JSON. Ask me what you need to know first." fresh="/claude-api build a service that turns uploaded invoices into structured JSON. Start a new project for it." explain="Explain how I’d use the Claude API to build a service that turns uploaded invoices into structured JSON" />

  <HomePrompt icon="Edit" title="Generate content" short="Generate" project="/claude-api in this project, add a tool that generates on-brand email copy from briefs. Ask me what you need to know first." fresh="/claude-api build a tool that generates on-brand email copy from briefs. Start a new project for it." explain="Explain how I’d use the Claude API to build a tool that generates on-brand email copy from briefs" />

  ## Explore Claude models

  If you’re unsure which model to use, start with [Claude Opus 5.6](https://platform.claude.com/docs/en/models/opus-5-6/overview), which suits most workloads. Use [Claude Fable 5.2](https://platform.claude.com/docs/en/models/fable-5-2/overview) for demanding reasoning and long-horizon agentic work, or when your evals on Claude Opus 5.6 at higher effort still fall short. All current models support text and image input, text output, multiple languages, and tool use. If your organization uses zero data retention, check the [data retention requirements](https://platform.claude.com/docs/en/manage-claude/api-and-data-retention#model-specific-data-retention-requirements) before you choose Claude Opus 5.6 or Claude Fable 5.2.

  | Model | Model ID | At a glance | Description | Input price per million tokens (MTok) | Output price per MTok |
  | ----- | ----- | ----- | ----- | ----- | ----- |
  | [Claude Fable 5.2](https://platform.claude.com/docs/en/models/fable-5-2/overview) | `claude-fable-5-2` | Most capable | For demanding reasoning and long-horizon agentic work | $8 | $40 |
  | [Claude Opus 5.6](https://platform.claude.com/docs/en/models/opus-5-6/overview) | `claude-opus-5-6` | Complex projects | For long-running agentic coding and knowledge work | $4 | $20 |
  | [Claude Sonnet 5.6](https://platform.claude.com/docs/en/models/sonnet-5-6/overview) | `claude-sonnet-5-6` | Everyday tasks | The best combination of speed and intelligence | $2 | $10 |
  | [Claude Haiku 5.5](https://platform.claude.com/docs/en/models/haiku-5-5/overview) | `claude-haiku-5-5` | Fastest | For high-volume, latency-sensitive tasks | From $0.10 | From $0.50 |

  [Compare models](https://platform.claude.com/docs/en/models/overview)
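
  To get a rough per-request cost from the listed prices, multiply each token count by its rate and divide by one million. This is a minimal sketch that uses only the base rates on this page. Haiku’s “from” prices apply to prompts up to 100,000 tokens; longer prompts cost $0.50 / input MTok and $2.50 / output MTok. The `estimate_cost` helper and the token counts are hypothetical.

```python
# (input, output) prices in USD per million tokens, copied from this page.
# Base rates only; Haiku's "from" prices apply to prompts up to 100,000 tokens.
PRICES = {
    "claude-fable-5-2": (8.00, 40.00),
    "claude-opus-5-6": (4.00, 20.00),
    "claude-sonnet-5-6": (2.00, 10.00),
    "claude-haiku-5-5": (0.10, 0.50),
}


def estimate_cost(model: str, input_tokens: int, output_tokens: int) -> float:
    """Hypothetical helper: estimated USD cost of one request."""
    input_price, output_price = PRICES[model]
    return (input_tokens * input_price + output_tokens * output_price) / 1_000_000


# Hypothetical workload: 2,000 input tokens and 500 output tokens per request.
for model in PRICES:
    print(f"{model}: ${estimate_cost(model, 2_000, 500):.5f}")
```

  For Claude Opus 5.6, that workload comes to (2,000 × 4 + 500 × 20) / 1,000,000 = 0.018 USD per request.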

  ## Choose how you build

  Run your own agent loop on the [Messages API](https://platform.claude.com/docs/en/build-with-claude/working-with-messages), or let [Claude Managed Agents](https://platform.claude.com/docs/en/managed-agents/overview) run the loop, tools, and sandbox for you.

  |  | Messages API | Claude Managed Agents |
  | ----- | ----- | ----- |
  | What it is | Direct access to Claude models | A prebuilt agent harness that runs on managed infrastructure |
  | Best for | Single-turn responses and low-level control | Complex, long-running agents |
  | Agent loop | You write the tool loop | Anthropic runs the tool loop and multiagent orchestration |
  | State | You manage the conversation history | Sessions keep history and files for you |
  | Sandbox | Bring your own | Linux container [hosted by Anthropic](https://platform.claude.com/docs/en/managed-agents/environments), or a [self-hosted sandbox](https://platform.claude.com/docs/en/managed-agents/self-hosted-sandboxes) |

  [Messages API quickstart](https://platform.claude.com/docs/en/get-started), [Managed Agents quickstart](https://platform.claude.com/docs/en/managed-agents/quickstart)
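
  Writing the tool loop and managing the history yourself can look roughly like this sketch. It assumes a response carries a `stop_reason` and a list of content blocks, with `tool_use` blocks answered by `tool_result` blocks; check the Messages API guide for the exact fields. `run_agent`, `fake_send`, and `count_open_tickets` are hypothetical, and `fake_send` stands in for a real API call so the example runs offline.

```python
def run_agent(send, tools, user_text, max_turns=10):
    """Hypothetical tool loop: call the model, run requested tools, repeat."""
    # You own the history and resend all of it on every call.
    messages = [{"role": "user", "content": user_text}]
    for _ in range(max_turns):
        response = send(messages)
        messages.append({"role": "assistant", "content": response["content"]})
        # Assumption: "tool_use" is the stop reason that asks for a tool call.
        if response["stop_reason"] != "tool_use":
            return messages
        # Run each requested tool and return its result under the matching id.
        results = [
            {
                "type": "tool_result",
                "tool_use_id": block["id"],
                "content": str(tools[block["name"]](**block["input"])),
            }
            for block in response["content"]
            if block["type"] == "tool_use"
        ]
        messages.append({"role": "user", "content": results})
    raise RuntimeError("agent did not finish within max_turns")


def count_open_tickets(queue):
    """Hypothetical tool backed by fixed sample data."""
    return {"support": 3}.get(queue, 0)


def fake_send(messages):
    """Hypothetical stand-in for the API: request one tool, then answer."""
    if len(messages) == 1:
        call = {
            "type": "tool_use",
            "id": "toolu_1",
            "name": "count_open_tickets",
            "input": {"queue": "support"},
        }
        return {"stop_reason": "tool_use", "content": [call]}
    count = messages[-1]["content"][0]["content"]
    answer = {"type": "text", "text": f"There are {count} open tickets."}
    return {"stop_reason": "end_turn", "content": [answer]}


history = run_agent(
    fake_send, {"count_open_tickets": count_open_tickets}, "How many tickets are open?"
)
print(history[-1]["content"][0]["text"])  # There are 3 open tickets.
```

  The `max_turns` cap keeps a model that continues to request tools from looping forever.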

  ## Install an SDK

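  Anthropic offers [client SDKs](https://platform.claude.com/docs/en/cli-sdks-libraries/overview) for Python, TypeScript, C#, Go, Java, PHP, Ruby, and Rust (beta), with built-in streaming, retries, and error handling. The examples below don’t pass credentials in code, so [set up authentication](https://platform.claude.com/docs/en/manage-claude/authentication) before you run them.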

  ### Python

  * [Python SDK docs](https://platform.claude.com/docs/en/cli-sdks-libraries/sdks/python)
  * [PyPI](https://pypi.org/project/anthropic/)

  ```bash
  pip install anthropic
  ```

  ```python Python
  import anthropic

  client = anthropic.Anthropic()
  message = client.messages.create(
      model="claude-opus-5-6",
      max_tokens=1024,
      messages=[{"role": "user", "content": "Hello, Claude"}],
  )
  print(message.content)
  ```
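
  `message.content` is a list of content blocks rather than a string. To print only the text, you can filter by block type. This minimal sketch assumes each block exposes a `type` attribute and that text blocks expose `text`; `response_text` is a hypothetical helper, and the sample blocks stand in for a real response.

```python
from types import SimpleNamespace


def response_text(content) -> str:
    """Hypothetical helper: join the text blocks and skip all other block types."""
    # Assumption: blocks have .type, and text blocks have .text.
    return "".join(block.text for block in content if block.type == "text")


# Stand-in for message.content so the example runs without an API call.
sample_content = [
    SimpleNamespace(type="text", text="Hello! "),
    SimpleNamespace(type="tool_use", name="lookup"),
    SimpleNamespace(type="text", text="How can I help?"),
]
print(response_text(sample_content))  # Hello! How can I help?
```

  With a real response, call `response_text(message.content)`.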

  ### TypeScript

  * [TypeScript SDK docs](https://platform.claude.com/docs/en/cli-sdks-libraries/sdks/typescript)
  * [npm](https://www.npmjs.com/package/@anthropic-ai/sdk)

  ```bash
  npm install @anthropic-ai/sdk
  ```

  ```typescript TypeScript
  import Anthropic from "@anthropic-ai/sdk";

  const client = new Anthropic();
  // Top-level await requires running this file as an ES module
  const message = await client.messages.create({
    model: "claude-opus-5-6",
    max_tokens: 1024,
    messages: [{ role: "user", content: "Hello, Claude" }]
  });
  console.log(message.content);
  ```

  ### C\#

  * [C# SDK docs](https://platform.claude.com/docs/en/cli-sdks-libraries/sdks/csharp)
  * [NuGet](https://www.nuget.org/packages/Anthropic)

  ```bash
  dotnet add package Anthropic
  ```

  ```csharp C#
  using Anthropic;
  using Anthropic.Models.Messages;

  var client = new AnthropicClient();
  var message = await client.Messages.Create(new()
  {
      Model = Model.ClaudeOpus5_6,
      MaxTokens = 1024,
      Messages = [new UserMessageParam { Content = "Hello, Claude" }]
  });
  Console.WriteLine(message);
  ```

  ### Go

  * [Go SDK docs](https://platform.claude.com/docs/en/cli-sdks-libraries/sdks/go)
  * [pkg.go.dev](https://pkg.go.dev/github.com/anthropics/anthropic-sdk-go/v2)

  ```bash
  go get github.com/anthropics/anthropic-sdk-go/v2
  ```

  ```go Go
  package main

  import (
  	"context"
  	"fmt"
  	"log"

  	"github.com/anthropics/anthropic-sdk-go/v2"
  )

  func main() {
  	client := anthropic.NewClient()
  	hello := anthropic.NewTextBlock("Hello, Claude")
  	params := anthropic.MessageNewParams{
  		Model:     anthropic.ModelClaudeOpus5_6,
  		MaxTokens: 1024,
  		Messages:  []anthropic.MessageParam{anthropic.NewUserMessage(hello)},
  	}
  	message, err := client.Messages.New(context.TODO(), params)
  	if err != nil {
  		log.Fatal(err)
  	}
  	fmt.Println(message.Content)
  }
  ```

  ### Java

  * [Java SDK docs](https://platform.claude.com/docs/en/cli-sdks-libraries/sdks/java)
  * [Maven Central](https://central.sonatype.com/artifact/com.anthropic/anthropic-java)

  ```kotlin
  // build.gradle.kts, inside the dependencies block
  implementation("com.anthropic:anthropic-java:3.27.0")
  ```

  ```java Java
  import com.anthropic.client.okhttp.AnthropicOkHttpClient;
  import com.anthropic.models.messages.MessageCreateParams;
  import com.anthropic.models.messages.Model;

  // Compact source file (no class declaration) and IO.println require Java 25 or later
  static void main() {
      var client = AnthropicOkHttpClient.fromEnv();
      var message = client.messages().create(MessageCreateParams.builder()
          .model(Model.CLAUDE_OPUS_5_6)
          .maxTokens(1024)
          .addUserMessage("Hello, Claude")
          .build());
      IO.println(message.content());
  }
  ```

  ### PHP

  * [PHP SDK docs](https://platform.claude.com/docs/en/cli-sdks-libraries/sdks/php)
  * [Packagist](https://packagist.org/packages/anthropic-ai/sdk)

  ```bash
  composer require "anthropic-ai/sdk" "guzzlehttp/guzzle:^7"
  ```

  ```php PHP
  <?php

  require 'vendor/autoload.php';

  use Anthropic\Client;
  use Anthropic\Messages\Model;

  $client = new Client();
  $message = $client->messages->create(
      model: Model::CLAUDE_OPUS_5_6,
      maxTokens: 1024,
      messages: [['role' => 'user', 'content' => 'Hello, Claude']],
  );
  print_r($message->content);
  ```

  ### Ruby

  * [Ruby SDK docs](https://platform.claude.com/docs/en/cli-sdks-libraries/sdks/ruby)
  * [RubyGems](https://rubygems.org/gems/anthropic)

  ```bash
  bundle add anthropic
  ```

  ```ruby Ruby
  require "anthropic"

  client = Anthropic::Client.new
  message = client.messages.create(
    model: Anthropic::Model::CLAUDE_OPUS_5_6,
    max_tokens: 1024,
    messages: [{ role: "user", content: "Hello, Claude" }]
  )
  puts(message.content)
  ```

  ### Rust (beta)

  * [Rust SDK docs](https://platform.claude.com/docs/en/cli-sdks-libraries/sdks/rust)
  * [crates.io](https://crates.io/crates/anthropic)

  ```bash
  cargo add anthropic
  cargo add tokio --features macros,rt-multi-thread
  ```

  ```rust Rust
  use anthropic::{
      Client,
      types::messages::{MessageCreateParams, MessageParam, Model},
  };

  #[tokio::main]
  async fn main() -> anthropic::Result<()> {
      let client = Client::from_env()?;
      let params = MessageCreateParams::builder()
          .model(Model::ClaudeOpus5_6)
          .max_tokens(1024)
          .messages([MessageParam::user("Hello, Claude")])
          .build();
      let message = client.messages().create(params).await?;
      println!("{}", message.text());
      Ok(())
  }
  ```

  ### CLI

  * [CLI docs](https://platform.claude.com/docs/en/cli-sdks-libraries/cli/quickstart)
  * [Releases](https://github.com/anthropics/anthropic-cli/releases)

  ```bash
  curl -fsSL https://platform.claude.com/install/ant.sh | sh
  ```

  ```bash CLI
  ant messages create \
    --model claude-opus-5-6 \
    --max-tokens 1024 \
    --message '{role: user, content: "Hello, Claude"}'
  ```

  ### cURL

  * [API reference](https://platform.claude.com/docs/en/api/overview)

  ```bash cURL
  # Gets an access token from the ant CLI, so install it and sign in first
  curl https://api.anthropic.com/v1/messages \
    -H "Authorization: Bearer $(ant auth print-credentials --access-token)" \
    -H "anthropic-version: 2026-10-21" \
    -H "content-type: application/json" \
    -d '{
      "model": "claude-opus-5-6",
      "max_tokens": 1024,
      "messages": [{"role": "user", "content": "Hello, Claude"}]
    }'
  ```
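
  Any HTTP client can send the same request. This sketch mirrors the URL, headers, and body of the cURL call using only the Python standard library, without the retries and error handling the SDKs provide. `access_token`, `build_request`, and `send` are hypothetical helpers, and `access_token` assumes the `ant` command prints only the token.

```python
import json
import subprocess
import urllib.request


def access_token() -> str:
    """Hypothetical helper: run the same ant command as the cURL example."""
    # Assumption: the command writes only the token to stdout.
    result = subprocess.run(
        ["ant", "auth", "print-credentials", "--access-token"],
        capture_output=True,
        text=True,
        check=True,
    )
    return result.stdout.strip()


def build_request(token: str, prompt: str) -> urllib.request.Request:
    """Hypothetical helper: build the POST request without sending it."""
    body = {
        "model": "claude-opus-5-6",
        "max_tokens": 1024,
        "messages": [{"role": "user", "content": prompt}],
    }
    return urllib.request.Request(
        "https://api.anthropic.com/v1/messages",
        data=json.dumps(body).encode("utf-8"),
        headers={
            "Authorization": f"Bearer {token}",
            "anthropic-version": "2026-10-21",
            "content-type": "application/json",
        },
        method="POST",
    )


def send(request: urllib.request.Request) -> dict:
    """Hypothetical helper: send the request and parse the JSON response."""
    with urllib.request.urlopen(request) as response:
        return json.load(response)


# Build a request with a placeholder token; nothing is sent over the network.
request = build_request("placeholder-token", "Hello, Claude")
print(request.get_method(), request.full_url)
```

  To make the real call, run `send(build_request(access_token(), "Hello, Claude"))`.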

  ## Explore features

  Connect Claude to your tools and data, and control how it responds. See the [features overview](https://platform.claude.com/docs/en/build-with-claude/overview) for the full list.

  <HomeFeatures>
    <HomeFeature title="Custom tools" href="https://platform.claude.com/docs/en/agents-and-tools/tool-use/define-tools" art="custom-tools">
      Claude asks to call a tool that you define; your code runs it and returns the result.
    </HomeFeature>

    <HomeFeature title="Structured outputs" href="https://platform.claude.com/docs/en/build-with-claude/structured-outputs" art="structured-outputs">
      Makes Claude’s response follow a JSON schema that you provide.
    </HomeFeature>

    <HomeFeature title="Effort" href="https://platform.claude.com/docs/en/build-with-claude/effort" art="effort">
      Controls how many tokens Claude spends on a response, trading thoroughness for token efficiency.
    </HomeFeature>

    <HomeFeature title="Vision" href="https://platform.claude.com/docs/en/build-with-claude/vision" art="vision">
      Claude can read and analyze images that you send to it.
    </HomeFeature>

    <HomeFeature title="MCP connector" href="https://platform.claude.com/docs/en/agents-and-tools/mcp-connector" art="mcp-connector">
      Connect Claude to remote MCP servers so it can call their tools, without running your own MCP client.
    </HomeFeature>

    <HomeFeature tile title="Streaming" href="https://platform.claude.com/docs/en/build-with-claude/streaming" art="streaming" />

    <HomeFeature tile title="Computer use" href="https://platform.claude.com/docs/en/agents-and-tools/tool-use/computer-use-tool" art="computer-use" />

    <HomeFeature tile title="Fast mode" href="https://platform.claude.com/docs/en/build-with-claude/fast-mode" art="fast-mode" />

    <HomeFeature tile title="Prompt caching" href="https://platform.claude.com/docs/en/build-with-claude/prompt-caching" art="prompt-caching" />
  </HomeFeatures>
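
  Features such as vision and custom tools can be combined in one request. This sketch builds a request body that pairs an image with a tool definition. It assumes images are sent as base64 `image` blocks and tools are described by `name`, `description`, and `input_schema`; confirm these fields in the vision and custom tools guides. The `record_invoice` tool and the `invoice_request` helper are hypothetical.

```python
import base64

# Hypothetical tool; its arguments are described with JSON Schema.
RECORD_INVOICE = {
    "name": "record_invoice",
    "description": "Save the vendor and total from an invoice.",
    "input_schema": {
        "type": "object",
        "properties": {
            "vendor": {"type": "string"},
            "total": {"type": "number"},
        },
        "required": ["vendor", "total"],
    },
}


def invoice_request(png_bytes: bytes) -> dict:
    """Hypothetical helper: request body with one image and one tool."""
    # Assumption: images travel as base64 text inside an "image" content block.
    image = {
        "type": "image",
        "source": {
            "type": "base64",
            "media_type": "image/png",
            "data": base64.b64encode(png_bytes).decode("ascii"),
        },
    }
    prompt = {"type": "text", "text": "Record this invoice."}
    return {
        "model": "claude-opus-5-6",
        "max_tokens": 1024,
        "tools": [RECORD_INVOICE],
        "messages": [{"role": "user", "content": [image, prompt]}],
    }


# Placeholder bytes; read a real PNG file before sending the request.
params = invoice_request(b"placeholder")
print([block["type"] for block in params["messages"][0]["content"]])  # ['image', 'text']
```

  With the Python SDK, a body like this could be passed as `client.messages.create(**params)`.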

  ## Use Claude on your cloud

  Keep the cloud account and billing you already have.

  * [Amazon Bedrock](https://platform.claude.com/docs/en/build-with-claude/claude-in-amazon-bedrock): Operated by AWS, inside the AWS security boundary.
  * [Claude Platform on AWS](https://platform.claude.com/docs/en/build-with-claude/claude-platform-on-aws): Operated by Anthropic and billed through AWS Marketplace.
  * [Claude Models on Google Cloud](https://platform.claude.com/docs/en/build-with-claude/claude-models-on-google-cloud/overview): Operated by Anthropic or Google and billed through Google Cloud.
  * [Microsoft Foundry](https://platform.claude.com/docs/en/build-with-claude/claude-in-microsoft-foundry): Azure-native endpoints, billed through the Azure Marketplace.

  ## Get started

  1. **Make your first API call:** Set up your environment, install an SDK, and send your first message to Claude. [Go to the quickstart](https://platform.claude.com/docs/en/get-started)
  2. **Choose how to authenticate:** Pick a credential based on where your code runs. On your own machine, sign in with the CLI. In CI or on a server with an identity provider, use Workload Identity Federation. Use a Developer API key when neither option works, such as with a tool that requires a key. [Read the authentication guide](https://platform.claude.com/docs/en/manage-claude/authentication)
  3. **Understand the Messages API:** Learn the core request and response structure, including multi-turn conversations, system prompts, and stop reasons. [Read the Messages API guide](https://platform.claude.com/docs/en/build-with-claude/working-with-messages)
  4. **Choose the right model:** Compare Claude models by capability and cost to pick the best fit for your use case. [See the models overview](https://platform.claude.com/docs/en/models/overview)
  5. **Explore features and tools:** Discover what Claude can do: thinking, web search, file handling, structured outputs, and more. [Browse the features overview](https://platform.claude.com/docs/en/build-with-claude/overview)
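
  The authentication advice in step 2 can be sketched as a small decision rule. The function and its parameters are hypothetical, and the order of the checks is an assumption: a tool that only accepts a key rules out the other options, so it is checked first.

```python
def choose_credential(
    on_own_machine: bool, has_identity_provider: bool, tool_needs_key: bool = False
) -> str:
    """Hypothetical helper: pick a credential based on where the code runs."""
    # Assumption: a tool that only accepts a key overrides the other options.
    if tool_needs_key:
        return "Developer API key"
    if on_own_machine:
        return "CLI sign-in"
    # CI or a server with an identity provider.
    if has_identity_provider:
        return "Workload Identity Federation"
    # Fallback when neither option works.
    return "Developer API key"


print(choose_credential(on_own_machine=False, has_identity_provider=True))
# Workload Identity Federation
```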

  ## What’s new

  * January 7, 2027: [Sensitive actions blocked for API keys by default](https://platform.claude.com/docs/en/release-notes/overview#sensitive-actions-by-api-key). By default, API keys can no longer perform sensitive actions, such as inviting members, in a Claude Console organization.
  * January 7, 2027: [Manage admins with the Admin API](https://platform.claude.com/docs/en/release-notes/overview#admin-api-manage-admins). The Admin API can now manage admins in most Claude Console organizations.
  * January 7, 2027: [Git-synced updates to member-owned plugins can wait for their content scan](https://platform.claude.com/docs/en/release-notes/overview#plugins-api-member-synced-updates-wait-for-scan). While an update waits for its scan, the member keeps the version they already have.
  * January 5, 2027: [Claude Opus 5.6 and Claude Fable with App Attest](https://platform.claude.com/docs/en/release-notes/overview#app-attest-opus-and-fable). iOS and macOS apps that use App Attest can now call Claude Opus 5.6 and Claude Fable models.
  * January 5, 2027: [Compliance API withholds some members’ saved instructions](https://platform.claude.com/docs/en/release-notes/overview#compliance-api-withheld-instructions). The Compliance API’s user preferences endpoint, which is in beta, now withholds some members’ saved instructions.

  [Release notes](https://platform.claude.com/docs/en/release-notes/overview)

  ## Additional resources

  * [Claude Cookbook](https://platform.claude.com/cookbook): Code samples and patterns
  * [Starter apps](https://github.com/anthropics/claude-quickstarts): Deployable projects to build on
  * [Courses](https://academy.claude.com/courses): Interactive courses to master Claude
  * [Claude Code](https://code.claude.com/docs): An agentic coding assistant

  ## Next steps

  * [Quickstart](https://platform.claude.com/docs/en/get-started): Make your first API call to Claude.
  * [Features overview](https://platform.claude.com/docs/en/build-with-claude/overview): Explore Claude’s advanced features.
  * [API reference](https://platform.claude.com/docs/en/api/overview): Look up endpoints, headers, and rate limits.
  * [Pricing](https://platform.claude.com/docs/en/about-claude/pricing): See prices for models and features.
</HomePage>
