---
title: Get started with Claude
url: https://platform.claude.com/docs/en/get-started
description: Make your first call to the Claude API from your terminal or your own code.
---

In this quickstart, you send Claude a question and get its answer. First, you create a Claude Console account and authenticate, either by signing in with the `ant` CLI or by creating an API key. Then you make one request with cURL, the `ant` CLI, or a short program that uses an Anthropic SDK.

## Before you begin

<Steps continues>
  <Step title="Create a Claude Console account">
    [Sign up](https://platform.claude.com/) for a Claude Console account, or sign in if you already have one.
  </Step>

  <Step title="Choose how to authenticate">
    For local development, signing in with the `ant` CLI is the recommended option. You can also use an API key.

    For code that runs in CI or on a server with an identity provider, set up [Workload Identity Federation](https://platform.claude.com/docs/en/manage-claude/workload-identity-federation) instead. For other ways to authenticate, see [Authentication](https://platform.claude.com/docs/en/manage-claude/authentication).

    Follow the steps for one option only: **CLI** or **API key**.
  </Step>
</Steps>

**CLI**

<Steps continued>
  <Step title="Install the CLI" stepNumber={3}>
    <Tabs noDeepLinks>
      <Tab title="curl (macOS, Linux, WSL)">
        ```bash
        curl -fsSL https://platform.claude.com/install/ant.sh | sh
        ```
      </Tab>

      <Tab title="Homebrew (macOS)">
        ```bash
        brew install anthropics/tap/ant
        ```
      </Tab>

      <Tab title="go install">
        Install the CLI from source with `go install`, which requires Go 1.26.11 or later:

        ```bash
        go install github.com/anthropics/anthropic-cli/v2/cmd/ant@latest
        ```

        `go install` places the binary in `$(go env GOPATH)/bin`. Add that directory to your `PATH` if it isn’t already there:

        ```bash
        export PATH="$PATH:$(go env GOPATH)/bin"
        ```
      </Tab>
    </Tabs>

    On Windows, you can install the CLI inside [Windows Subsystem for Linux (WSL)](https://learn.microsoft.com/windows/wsl/install) with the curl command. If you sign in with the CLI inside WSL, also run your code there so that it finds your sign-in.
  </Step>

  <Step title="Sign in" stepNumber={4}>
    ```bash CLI
    ant auth login
    ```

    The command opens your browser. The first time you sign in, select an organization (if you belong to more than one) and then a workspace.

    After you sign in, the SDK and the CLI use your credentials automatically unless `ANTHROPIC_API_KEY` is set (see [Which credential is used](https://platform.claude.com/docs/en/manage-claude/authentication#which-credential-is-used)).
  </Step>
</Steps>
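
If a later request can’t find your CLI sign-in, two local conditions are worth checking: whether `ant` is on your `PATH`, and whether `ANTHROPIC_API_KEY` is set and overriding your credentials. The following is a minimal sketch of that check. `check_cli_setup` is a hypothetical helper, not part of the CLI or SDK, and it assumes that any value of the variable (even an empty one) is worth flagging.

```python
import os
import shutil


def check_cli_setup(env):
    """Hypothetical helper: list local conditions that can block CLI credentials."""
    problems = []
    # shutil.which searches the given PATH string for an executable named "ant".
    if shutil.which("ant", path=env.get("PATH", "")) is None:
        problems.append("ant is not on PATH")
    # Assumption: flag the variable whenever it is present, even if empty.
    if "ANTHROPIC_API_KEY" in env:
        problems.append("ANTHROPIC_API_KEY is set and may override your CLI sign-in")
    return problems


if __name__ == "__main__":
    for line in check_cli_setup(os.environ) or ["No problems found"]:
        print(line)
```

The sketch only inspects your environment; it doesn’t confirm that your sign-in is valid. To remove the variable from the current bash session, run `unset ANTHROPIC_API_KEY`.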

**API key**

<Steps continued>
  <Step title="Create an API key" stepNumber={3}>
    Follow the steps in [Get your Claude API key](https://platform.claude.com/docs/en/get-api-key#create-an-api-key).
  </Step>

  <Step title="Set the environment variable" stepNumber={4}>
    Set the key as an environment variable for your current shell session, replacing the placeholder with your key:

    ```bash
    export ANTHROPIC_API_KEY="sk-ant-..."
    ```

    The SDK and the CLI read `ANTHROPIC_API_KEY` automatically. To set it for every new shell or on Windows, see [API key](https://platform.claude.com/docs/en/cli-sdks-libraries/cli/authentication#api-key) on the CLI authentication options page.
  </Step>
</Steps>
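
An exported variable is visible only to programs started from that shell session. To confirm that your code can see the key without printing the secret, you can run something like this sketch from the same terminal. `describe_key` is a hypothetical helper, and it only checks for a few likely copy-and-paste mistakes; it doesn’t verify the key with the API.

```python
import os


def describe_key(env):
    """Hypothetical helper: report the key's status without revealing its value."""
    key = env.get("ANTHROPIC_API_KEY", "")
    if not key:
        return "not set in this session"
    if key == "sk-ant-...":
        # The placeholder from the export command was pasted unchanged.
        return "still the placeholder value"
    if key != key.strip():
        # Assumption: leading or trailing whitespace came from copying the key.
        return "has leading or trailing whitespace"
    return f"set ({len(key)} characters)"


if __name__ == "__main__":
    print("ANTHROPIC_API_KEY:", describe_key(os.environ))
```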

## Call the API
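
Each tab in this section asks the same question with the same model and token limit. In the cURL requests, only the authentication header differs between the two options. As a rough illustration, this sketch builds that request with the Python standard library without sending it. The URL, headers, and body come from the cURL tab; `build_request` and the credential values are hypothetical.

```python
import json
import urllib.request


def build_request(question, api_key=None, access_token=None):
    """Hypothetical helper: build (but do not send) the quickstart request."""
    headers = {"content-type": "application/json", "anthropic-version": "2026-10-21"}
    if api_key:
        # API key option: the key goes in the x-api-key header.
        headers["x-api-key"] = api_key
    elif access_token:
        # CLI option: the access token is sent as a bearer token.
        headers["Authorization"] = f"Bearer {access_token}"
    else:
        raise ValueError("Provide an API key or an access token")

    body = {
        "model": "claude-opus-5-6",
        "max_tokens": 1000,
        "messages": [{"role": "user", "content": question}],
    }
    return urllib.request.Request(
        "https://api.anthropic.com/v1/messages",
        data=json.dumps(body).encode("utf-8"),
        headers=headers,
        method="POST",
    )


# Hypothetical credential value, for illustration only.
request = build_request("Hello, Claude", api_key="example-key")
print(request.get_method(), request.full_url)
```

With a real credential, passing the result to `urllib.request.urlopen` would send it. The CLI and SDKs handle these headers for you.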

<Tabs>
  <Tab title="cURL">
    <Steps>
      <Step title="Make your first API call" stepNumber={5}>
        **CLI**

        Send a `POST` request to the Messages API, using [the access token from your CLI sign-in](https://platform.claude.com/docs/en/cli-sdks-libraries/cli/scripting#authenticate-curl-requests-with-cli-credentials) as a bearer token:

        ```bash cURL
        curl https://api.anthropic.com/v1/messages \
          -H "content-type: application/json" \
          -H "Authorization: Bearer $(ant auth print-credentials --access-token)" \
          -H "anthropic-version: 2026-10-21" \
          -d '{
            "model": "claude-opus-5-6",
            "max_tokens": 1000,
            "messages": [
              {
                "role": "user",
                "content": "What should I search for to find the latest developments in renewable energy?"
              }
            ]
          }'
        ```

        **API key**

        Send a `POST` request to the Messages API, passing your key in the `x-api-key` header:

        ```bash cURL
        curl https://api.anthropic.com/v1/messages \
          -H "content-type: application/json" \
          -H "x-api-key: $ANTHROPIC_API_KEY" \
          -H "anthropic-version: 2026-10-21" \
          -d '{
            "model": "claude-opus-5-6",
            "max_tokens": 1000,
            "messages": [
              {
                "role": "user",
                "content": "What should I search for to find the latest developments in renewable energy?"
              }
            ]
          }'
        ```

        With either option, the API returns a JSON response that contains Claude’s message:

        ```json Output
        {
          "model": "claude-opus-5-6",
          "id": "msg_013mHbppMPd2PrVJzGMZPt2D",
          "type": "message",
          "role": "assistant",
          "content": [
            {
              "type": "text",
              "text": "Here are some effective search strategies to find the latest developments in renewable energy:\n\n## General Search Terms\n- \"Renewable energy news 2025\"\n- ..."
            }
          ],
          "stop_reason": "end_turn",
          "stop_sequence": null,
          "stop_details": null,
          "usage": {
            "input_tokens": 21,
            "output_tokens": 305
          }
        }
        ```
      </Step>
    </Steps>
  </Tab>

  <Tab title="CLI">
    <Steps>
      <Step title="Make your first API call" stepNumber={5}>
        **API key**

        If you chose the API key option earlier, install the CLI first:

        <Tabs noDeepLinks>
          <Tab title="curl (macOS, Linux, WSL)">
            ```bash
            curl -fsSL https://platform.claude.com/install/ant.sh | sh
            ```
          </Tab>

          <Tab title="Homebrew (macOS)">
            ```bash
            brew install anthropics/tap/ant
            ```
          </Tab>

          <Tab title="go install">
            Install the CLI from source with `go install`, which requires Go 1.26.11 or later:

            ```bash
            go install github.com/anthropics/anthropic-cli/v2/cmd/ant@latest
            ```

            `go install` places the binary in `$(go env GOPATH)/bin`. Add that directory to your `PATH` if it isn’t already there:

            ```bash
            export PATH="$PATH:$(go env GOPATH)/bin"
            ```
          </Tab>
        </Tabs>

        On Windows, install the CLI inside [Windows Subsystem for Linux (WSL)](https://learn.microsoft.com/windows/wsl/install) with the curl command. If you sign in with the CLI inside WSL, run your code inside WSL too so that it can find your credentials.

        With either authentication option, run `ant messages create` from your terminal:

        ```bash CLI
        ant messages create \
          --model claude-opus-5-6 \
          --max-tokens 1000 \
          --message '{
            role: user,
            content: "What should I search for to find the latest developments in renewable energy?"
          }'
        ```

        The CLI prints the JSON response:

        ```json Output
        {
          "model": "claude-opus-5-6",
          "id": "msg_01N1ycuCkM5Mzd7WhTU4fwST",
          "type": "message",
          "role": "assistant",
          "content": [
            {
              "type": "text",
              "text": "Here are some effective search strategies to find the latest developments in renewable energy:\n\n## General Search Terms\n- \"Renewable energy news 2025\"\n- ..."
            }
          ],
          "stop_reason": "end_turn",
          "stop_sequence": null,
          "stop_details": null,
          "usage": { "input_tokens": 21, "output_tokens": 305 }
        }
        ```
      </Step>
    </Steps>
  </Tab>

  <Tab title="Python">
    <Steps>
      <Step title="Create a project and install the SDK" stepNumber={5}>
        ```bash
        mkdir claude-quickstart && cd claude-quickstart
        python3 -m venv .venv && source .venv/bin/activate
        pip install anthropic
        ```
      </Step>

      <Step title="Create your code" stepNumber={6}>
        Create a file called `quickstart.py`:

        ```python Python
        import anthropic

        # Uses ANTHROPIC_API_KEY if it's set, otherwise your CLI sign-in.
        client = anthropic.Anthropic()

        message = client.messages.create(
            model="claude-opus-5-6",
            max_tokens=1000,
            messages=[
                {
                    "role": "user",
                    "content": "What should I search for to find the latest developments in renewable energy?",
                }
            ],
        )

        # The response content is a list of blocks; print only the text blocks.
        for block in message.content:
            if block.type == "text":
                print(block.text)
        ```
      </Step>

      <Step title="Run your code" stepNumber={7}>
        ```bash
        python quickstart.py
        ```

        ```text Output wrap
        Here are some effective search strategies to find the latest developments in renewable energy:

        ## General Search Terms
        - "Renewable energy news 2025"
        - ...
        ```
      </Step>
    </Steps>
  </Tab>

  <Tab title="TypeScript">
    <Steps>
      <Step title="Create a project and install the SDK" stepNumber={5}>
        ```bash
        mkdir claude-quickstart && cd claude-quickstart
        npm init -y
        npm pkg set type=module
        npm install @anthropic-ai/sdk
        ```
      </Step>

      <Step title="Create your code" stepNumber={6}>
        Create a file called `quickstart.ts`:

        ```typescript TypeScript
        import Anthropic from "@anthropic-ai/sdk";

        // Uses ANTHROPIC_API_KEY if it's set, otherwise your CLI sign-in.
        const client = new Anthropic();

        const message = await client.messages.create({
          model: "claude-opus-5-6",
          max_tokens: 1000,
          messages: [
            {
              role: "user",
              content: "What should I search for to find the latest developments in renewable energy?"
            }
          ]
        });

        // The response content is a list of blocks; print only the text blocks.
        for (const block of message.content) {
          if (block.type === "text") {
            console.log(block.text);
          }
        }
        ```
      </Step>

      <Step title="Run your code" stepNumber={7}>
        ```bash
        npx tsx quickstart.ts
        ```

        ```text Output wrap
        Here are some effective search strategies to find the latest developments in renewable energy:

        ## General Search Terms
        - "Renewable energy news 2025"
        - ...
        ```
      </Step>
    </Steps>
  </Tab>

  <Tab title="C#">
    <Steps>
      <Step title="Create a project and install the SDK" stepNumber={5}>
        Create a new console project and add the Anthropic package:

        ```bash
        dotnet new console -n ClaudeQuickstart
        cd ClaudeQuickstart
        dotnet add package Anthropic
        ```
      </Step>

      <Step title="Create your code" stepNumber={6}>
        Replace the contents of `Program.cs`:

        ```csharp C#
        using Anthropic;
        using Anthropic.Models.Messages;

        // Uses ANTHROPIC_API_KEY if it's set, otherwise your CLI sign-in.
        var client = new AnthropicClient();

        var message = await client.Messages.Create(new MessageCreateParams
        {
            Model = Model.ClaudeOpus5_6,
            MaxTokens = 1000,
            Messages =
            [
                new UserMessageParam
                {
                    Content = "What should I search for to find the latest developments in renewable energy?",
                },
            ],
        });

        // The response content is a list of blocks; print only the text blocks.
        foreach (var block in message.Content)
        {
            if (block.TryPickText(out var textBlock))
            {
                Console.WriteLine(textBlock.Text);
            }
        }
        ```
      </Step>

      <Step title="Run your code" stepNumber={7}>
        ```bash
        dotnet run
        ```

        ```text Output wrap
        Here are some effective search strategies to find the latest developments in renewable energy:

        ## General Search Terms
        - "Renewable energy news 2025"
        - ...
        ```
      </Step>
    </Steps>
  </Tab>

  <Tab title="Go">
    <Steps>
      <Step title="Create a project and install the SDK" stepNumber={5}>
        Create a new module and add the Anthropic SDK:

        ```bash
        mkdir claude-quickstart && cd claude-quickstart
        go mod init claude-quickstart
        go get github.com/anthropics/anthropic-sdk-go/v2
        ```
      </Step>

      <Step title="Create your code" stepNumber={6}>
        Create a file called `main.go`:

        ```go Go
        package main

        import (
        	"context"
        	"fmt"
        	"log"

        	"github.com/anthropics/anthropic-sdk-go/v2"
        )

        func main() {
        	// Uses ANTHROPIC_API_KEY if it's set, otherwise your CLI sign-in.
        	client := anthropic.NewClient()

        	message, err := client.Messages.New(context.Background(), anthropic.MessageNewParams{
        		Model:     anthropic.ModelClaudeOpus5_6,
        		MaxTokens: 1000,
        		Messages: []anthropic.MessageParam{
        			anthropic.NewUserMessage(anthropic.NewTextBlock("What should I search for to find the latest developments in renewable energy?")),
        		},
        	})
        	if err != nil {
        		log.Fatal(err)
        	}

        	// The response content is a list of blocks; print only the text blocks.
        	for _, block := range message.Content {
        		if textBlock, ok := block.AsAny().(anthropic.TextBlock); ok {
        			fmt.Println(textBlock.Text)
        		}
        	}
        }
        ```
      </Step>

      <Step title="Run your code" stepNumber={7}>
        ```bash
        go run .
        ```

        ```text Output wrap
        Here are some effective search strategies to find the latest developments in renewable energy:

        ## General Search Terms
        - "Renewable energy news 2025"
        - ...
        ```
      </Step>
    </Steps>
  </Tab>

  <Tab title="Java">
    <Steps>
      <Step title="Set up your project" stepNumber={5}>
        You need a JDK (25 or later) and either [Gradle](https://gradle.org/install/) or [Maven](https://maven.apache.org/install.html) on your `PATH`. Create a directory for your project with a Java source directory inside it:

        ```bash
        mkdir -p claude-quickstart/src/main/java && cd claude-quickstart
        ```

        Then add a build file. The examples pin SDK version 3.27.0; check [Maven Central](https://central.sonatype.com/artifact/com.anthropic/anthropic-java) for the current version.

        <Tabs>
          <Tab title="Gradle">
            Save this as `build.gradle.kts`:

            ```kotlin
            plugins {
                application
            }

            repositories {
                mavenCentral()
            }

            java {
                toolchain {
                    languageVersion = JavaLanguageVersion.of(25)
                }
            }

            dependencies {
                implementation("com.anthropic:anthropic-java:3.27.0")
            }

            application {
                mainClass = "QuickStart"
            }
            ```
          </Tab>

          <Tab title="Maven">
            Save this as `pom.xml`:

            ```xml
            <project xmlns="http://maven.apache.org/POM/4.0.0">
              <modelVersion>4.0.0</modelVersion>
              <groupId>com.example</groupId>
              <artifactId>quickstart</artifactId>
              <version>1.0-SNAPSHOT</version>
              <properties>
                <maven.compiler.release>25</maven.compiler.release>
                <project.build.sourceEncoding>UTF-8</project.build.sourceEncoding>
              </properties>
              <dependencies>
                <dependency>
                  <groupId>com.anthropic</groupId>
                  <artifactId>anthropic-java</artifactId>
                  <version>3.27.0</version>
                </dependency>
              </dependencies>
            </project>
            ```
          </Tab>
        </Tabs>
      </Step>

      <Step title="Create your code" stepNumber={6}>
        Save this as `QuickStart.java` in the `src/main/java/` directory you created:

        ```java Java
        import com.anthropic.client.okhttp.AnthropicOkHttpClient;
        import com.anthropic.models.messages.Message;
        import com.anthropic.models.messages.MessageCreateParams;
        import com.anthropic.models.messages.Model;

        static void main() {
            // Uses ANTHROPIC_API_KEY if it's set, otherwise your CLI sign-in.
            var client = AnthropicOkHttpClient.fromEnv();

            var params = MessageCreateParams.builder()
                .model(Model.CLAUDE_OPUS_5_6)
                .maxTokens(1000)
                .addUserMessage(
                    "What should I search for to find the latest developments in renewable energy?"
                )
                .build();

            Message message = client.messages().create(params);
            // The response content is a list of blocks; print only the text blocks.
            for (var block : message.content()) {
                block.text().ifPresent(textBlock -> IO.println(textBlock.text()));
            }
        }
        ```
      </Step>

      <Step title="Run your code" stepNumber={7}>
        <Tabs>
          <Tab title="Gradle">
            ```bash
            gradle run
            ```
          </Tab>

          <Tab title="Maven">
            ```bash
            mvn compile exec:java -Dexec.mainClass=QuickStart
            ```
          </Tab>
        </Tabs>

        ```text Output wrap
        Here are some effective search strategies to find the latest developments in renewable energy:

        ## General Search Terms
        - "Renewable energy news 2025"
        - ...
        ```
      </Step>
    </Steps>
  </Tab>

  <Tab title="PHP">
    <Steps>
      <Step title="Create a project and install the SDK" stepNumber={5}>
        ```bash
        mkdir claude-quickstart && cd claude-quickstart
        composer require "anthropic-ai/sdk" "guzzlehttp/guzzle:^7"
        ```
      </Step>

      <Step title="Create your code" stepNumber={6}>
        Create a file called `quickstart.php`:

        ```php PHP
        <?php
        require 'vendor/autoload.php';

        use Anthropic\Client;
        use Anthropic\Messages\Model;
        use Anthropic\Messages\TextBlock;

        // Uses ANTHROPIC_API_KEY if it's set, otherwise your CLI sign-in.
        $client = new Client();

        $message = $client->messages->create(
            model: Model::CLAUDE_OPUS_5_6,
            maxTokens: 1000,
            messages: [
                [
                    'role' => 'user',
                    'content' => 'What should I search for to find the latest developments in renewable energy?',
                ],
            ],
        );

        // The response content is a list of blocks; print only the text blocks.
        foreach ($message->content as $block) {
            if ($block instanceof TextBlock) {
                echo $block->text . PHP_EOL;
            }
        }
        ```
      </Step>

      <Step title="Run your code" stepNumber={7}>
        ```bash
        php quickstart.php
        ```

        ```text Output wrap
        Here are some effective search strategies to find the latest developments in renewable energy:

        ## General Search Terms
        - "Renewable energy news 2025"
        - ...
        ```
      </Step>
    </Steps>
  </Tab>

  <Tab title="Ruby">
    <Steps>
      <Step title="Create a project and install the SDK" stepNumber={5}>
        ```bash
        mkdir claude-quickstart && cd claude-quickstart
        bundle init
        bundle add anthropic
        ```
      </Step>

      <Step title="Create your code" stepNumber={6}>
        Create a file called `quickstart.rb`:

        ```ruby Ruby
        require "anthropic"

        # Uses ANTHROPIC_API_KEY if it's set, otherwise your CLI sign-in.
        client = Anthropic::Client.new

        message = client.messages.create(
          model: Anthropic::Model::CLAUDE_OPUS_5_6,
          max_tokens: 1000,
          messages: [
            {
              role: "user",
              content: "What should I search for to find the latest developments in renewable energy?"
            }
          ]
        )

        # The response content is a list of blocks; print only the text blocks.
        message.content.each do |block|
          puts block.text if block.is_a?(Anthropic::Models::TextBlock)
        end
        ```
      </Step>

      <Step title="Run your code" stepNumber={7}>
        ```bash
        bundle exec ruby quickstart.rb
        ```

        ```text Output wrap
        Here are some effective search strategies to find the latest developments in renewable energy:

        ## General Search Terms
        - "Renewable energy news 2025"
        - ...
        ```
      </Step>
    </Steps>
  </Tab>

  <Tab title="Rust">
    <Steps>
      <Step title="Create a project and install the SDK" stepNumber={5}>
        ```bash
        cargo new claude-quickstart && cd claude-quickstart
        cargo add anthropic
        cargo add tokio --features macros,rt-multi-thread
        ```
      </Step>

      <Step title="Create your code" stepNumber={6}>
        Replace the contents of `src/main.rs`:

        ```rust Rust
        use anthropic::{
            Client,
            types::messages::{MessageCreateParams, MessageParam, Model},
        };

        #[tokio::main]
        async fn main() -> anthropic::Result<()> {
            // Uses ANTHROPIC_API_KEY if it's set, otherwise your CLI sign-in.
            let client = Client::from_env()?;

            let question = MessageParam::user(
                "What should I search for to find the latest developments in renewable energy?",
            );
            let params = MessageCreateParams::builder()
                .model(Model::ClaudeOpus5_6)
                .max_tokens(1000)
                .messages([question])
                .build();
            let message = client.messages().create(params).await?;

            println!("{}", message.text());
            Ok(())
        }
        ```
      </Step>

      <Step title="Run your code" stepNumber={7}>
        ```bash
        cargo run
        ```

        ```text Output wrap
        Here are some effective search strategies to find the latest developments in renewable energy:

        ## General Search Terms
        - "Renewable energy news 2025"
        - ...
        ```
      </Step>
    </Steps>
  </Tab>
</Tabs>
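
The cURL and CLI tabs print the raw JSON response, so you need to extract the answer yourself. This minimal sketch shows one way to do that, using a trimmed copy of the sample response with shortened text. `summarize` is a hypothetical helper, and it treats a `stop_reason` of `max_tokens` as a sign that the answer was cut off.

```python
import json

# Trimmed copy of the sample response; the text is shortened for illustration.
RAW = """{
  "content": [{"type": "text", "text": "Here are some effective search strategies"}],
  "stop_reason": "end_turn",
  "usage": {"input_tokens": 21, "output_tokens": 305}
}"""


def summarize(raw):
    """Hypothetical helper: return (text, truncated, total_tokens) from a response."""
    message = json.loads(raw)
    # content is a list of blocks; keep only the text blocks.
    text = "".join(b["text"] for b in message["content"] if b["type"] == "text")
    # max_tokens means generation stopped at the limit set in the request.
    truncated = message["stop_reason"] == "max_tokens"
    usage = message["usage"]
    return text, truncated, usage["input_tokens"] + usage["output_tokens"]


text, truncated, total_tokens = summarize(RAW)
print(text)
print(f"truncated={truncated}, total_tokens={total_tokens}")
# Second line prints: truncated=False, total_tokens=326
```

If `truncated` is `True`, try the request again with a larger `max_tokens` value.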

## Next steps

You made your first API call. Next, learn the Messages API patterns you’ll use in every Claude integration.

<Card title="Using the Messages API" icon="messages" href="https://platform.claude.com/docs/en/build-with-claude/working-with-messages">
  Learn about multi-turn conversations, system prompts, stop reasons, and other core patterns.
</Card>

Once you’re comfortable with the basics, explore further:

<CardGroup cols={2}>
  <Card title="Models overview" icon="brain" href="https://platform.claude.com/docs/en/models/overview">
    Compare Claude models by capability and cost.
  </Card>

  <Card title="Features overview" icon="list" href="https://platform.claude.com/docs/en/build-with-claude/overview">
    Browse all Claude capabilities: tools, context management, structured outputs, and more.
  </Card>

  <Card title="Client SDKs" icon="code-brackets" href="https://platform.claude.com/docs/en/cli-sdks-libraries/overview">
    Read the reference documentation for Python, TypeScript, C#, and other client libraries.
  </Card>

  <Card title="Authentication" icon="lock" href="https://platform.claude.com/docs/en/manage-claude/authentication">
    Compare CLI sign-in, Workload Identity Federation, App Attest, and API keys.
  </Card>
</CardGroup>
