---
title: Get your Claude API key
url: https://platform.claude.com/docs/en/get-api-key
description: Create a Developer API key for the Claude API in the Claude Console, store it safely, and set it in your environment.
---

A Developer API key is a secret that lets your code call Claude. The steps on this page create one in the Claude Console and set it in the `ANTHROPIC_API_KEY` environment variable, which the SDK and the CLI read.

**Is this the key you need?** A Developer API key calls Claude, and an [Admin API key](https://platform.claude.com/docs/en/manage-claude/admin-api-keys) manages an organization. To compare them, see the [two kinds of API key](https://platform.claude.com/docs/en/manage-claude/authentication#api-keys).

**You might not need a key.** To choose an authentication method that doesn’t use one, see [Choose your path](https://platform.claude.com/docs/en/manage-claude/authentication#choose-your-path) on the Authentication page.

## Before you begin

Your role must allow you to create a key. To check which roles can, see [Who can create which key](https://platform.claude.com/docs/en/manage-claude/api-keys#who-can-create-which-key) on the Developer API keys page.

## Create a Developer API key

<Steps>
  <Step title="Sign in to the Claude Console">
    Go to the [Claude Console](https://platform.claude.com/) and sign in. If you don’t have an account, create one.
  </Step>

  <Step title="Open the API keys page">
    In the Claude Console, open the [API keys](https://platform.claude.com/keys/api-keys) page (`platform.claude.com/keys/api-keys`).
  </Step>

  <Step title="Create a key">
    Click **Create key**. If the dialog first offers other ways to connect, click **Somewhere else**. Then name the key and choose its settings:

    * **Expires:** how long the key lasts. You can’t change it later (see [Key expiration](https://platform.claude.com/docs/en/manage-claude/api-keys#key-expiration) on the Developer API keys page).

    * **Linked account:** who the key acts as (see [Key types](https://platform.claude.com/docs/en/manage-claude/api-keys#key-types) on the Developer API keys page):

      * Your name, marked **(you)**, for a personal key.
      * A service account, for a service account key. Only organization admins can pick one.
      * **Not linked**, for a legacy workspace key. Don’t use it for new integrations.

    * **Scope:** the workspace the key works in. If the key needs to work in several workspaces, choose **Organization**. With that scope, each Claude API request must name a workspace in the `anthropic-workspace-id` header (see [Select a workspace](https://platform.claude.com/docs/en/manage-claude/api-keys#select-a-workspace) on the Developer API keys page).
  </Step>

  <Step title="Copy and store the key">
    The Console shows the full key only once. Copy it and store it somewhere safe, such as a secrets manager. If you lose it, create a new key.
  </Step>
</Steps>
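
The **Scope** setting changes which headers a request needs. The following is a minimal sketch that reads the key from `ANTHROPIC_API_KEY` and sends it in the `Authorization` header as `Bearer <token>`, alongside `anthropic-version: 2026-10-21`. The `claude_headers` function and the `WORKSPACE_ID` variable are hypothetical names used for illustration.

```bash
# Hypothetical helper: print the request headers, one per line.
# The key goes in the Authorization header and the API version is 2026-10-21.
claude_headers() {
  printf 'Authorization: Bearer %s\n' "$ANTHROPIC_API_KEY"
  printf 'anthropic-version: 2026-10-21\n'

  # WORKSPACE_ID is a hypothetical variable. Set it when the key's scope
  # is Organization, so the request names a workspace.
  if [ -n "${WORKSPACE_ID:-}" ]; then
    printf 'anthropic-workspace-id: %s\n' "$WORKSPACE_ID"
  fi
}
```

With cURL 7.55.0 or later, you could pipe the headers in, for example `claude_headers | curl -H @- https://api.anthropic.com/v1/models`. Reading headers from standard input keeps the key out of cURL’s command-line arguments.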

If the **Create key** button is missing or disabled, your role might not allow key creation, or an organization admin might have turned it off. To find out why and what to do, see [Who can create which key](https://platform.claude.com/docs/en/manage-claude/api-keys#who-can-create-which-key) on the Developer API keys page.

These steps are for the Claude API. If you use Claude through a [cloud platform](https://platform.claude.com/docs/en/api/overview#claude-api-vs-cloud-platforms), follow that platform’s authentication steps instead.

## Use your Developer API key

Set the key as an environment variable for your current shell session:

```bash
export ANTHROPIC_API_KEY="sk-ant-..."
```
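
Typing the key into an `export` command can leave it in your shell history. One possible alternative, assuming Bash, is to paste the key at a hidden prompt. The `set_anthropic_key` function in this sketch is a hypothetical name.

```bash
# Hypothetical helper: prompt for the key and export it for this session.
set_anthropic_key() {
  printf 'API key: ' >&2
  # -s hides the input, and -r keeps backslashes literal.
  IFS= read -rs ANTHROPIC_API_KEY
  printf '\n' >&2
  # Export the variable so programs started from this shell can read it.
  export ANTHROPIC_API_KEY
}
```

Run `set_anthropic_key`, paste the key, and press Enter. The history records the function call, not the key.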

The SDK and the CLI read `ANTHROPIC_API_KEY` automatically. To set it for every new shell or on Windows, see [API key](https://platform.claude.com/docs/en/cli-sdks-libraries/cli/authentication#api-key) on the CLI authentication options page.
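
Programs you start from the shell see the variable only if it’s exported. This minimal sketch checks for that without printing the key. The `check_anthropic_key` function is a hypothetical name, and the `sk-ant-` prefix check assumes your key follows the format of the `sk-ant-...` placeholder.

```bash
# Hypothetical helper: report whether child processes can see the key.
check_anthropic_key() {
  local key
  # printenv runs as a child process, so it sees only exported variables.
  key="$(printenv ANTHROPIC_API_KEY || true)"

  case "$key" in
    "")           echo "not exported"; return 1 ;;
    "sk-ant-...") echo "still the placeholder"; return 1 ;;
    sk-ant-*)     echo "exported" ;;  # Assumed key prefix
    *)            echo "unexpected prefix"; return 1 ;;
  esac
}
```

The check is local only. It doesn’t confirm that the key is valid or unexpired.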

To run the docs’ cURL samples with your key, see [Run the docs’ samples with a key](https://platform.claude.com/docs/en/manage-claude/api-keys#run-the-docs-samples-with-a-key) on the Developer API keys page.

For key types, expiration, and key management with the Admin API, see [Developer API keys](https://platform.claude.com/docs/en/manage-claude/api-keys).

## Next steps

<CardGroup cols={2}>
  <Card title="Get started with Claude" icon="code" href="https://platform.claude.com/docs/en/get-started">
    Make your first request to Claude.
  </Card>
</CardGroup>
