---
title: API usage primer for Claude
url: https://platform.claude.com/docs/en/claude_api_primer
description: The basics of the Claude API on one page, written for Claude and other agents.
---

This page gives Claude, or any other agent that writes code against the Claude API, the basics in one place. It covers model IDs, Messages API requests with text and images, thinking, tool use and its errors, JSON output, and streaming. The instructions on this page are for whoever sends the request, and “Claude” is the model that answers it.

For the rest, see the [Messages API reference](https://platform.claude.com/docs/en/api/messages/create) and the guides that each section links to.

## Models

| Role | Model and ID |
| ----- | ----- |
| Recommended default for most work, including complex agentic coding | Claude Opus 5.6 (`claude-opus-5-6`) |
| Step up for the hardest long-running agentic and research tasks, at 2x Claude Opus 5.6 pricing | Claude Fable 5.2 (`claude-fable-5-2`) |
| For tasks that need both speed and intelligence | Claude Sonnet 5.6 (`claude-sonnet-5-6`) |
| For fast, cost-effective tasks | Claude Haiku 5.5 (`claude-haiku-5-5`) |
| Previous Opus model | Claude Opus 5.5 (`claude-opus-5-5`) |
| Previous Sonnet model | Claude Sonnet 5.5 (`claude-sonnet-5-5`) |
| Previous Haiku model | Claude Haiku 4.5 (`claude-haiku-4-5-20251001`) |

Of these models, only Claude Opus 5.6 and Claude Fable 5.2 require 30-day data retention. Some organizations qualify to use them with zero data retention (ZDR) instead. If you have a ZDR arrangement or use a cloud platform, check the [model-specific data retention requirements](https://platform.claude.com/docs/en/manage-claude/api-and-data-retention#model-specific-data-retention-requirements) first. The Claude API returns a 400 error if your configuration doesn’t meet them.

## Calling the API

### Basic request and response

<CodeGroup exclude="shell:cURL, typescript, csharp, go, java, php, ruby">
  ```bash CLI
  ant messages create \
    --model claude-opus-5-6 \
    --max-tokens 1024 \
    --message '{"role": "user", "content": "Hello, Claude"}'
  ```

  ```python Python
  import anthropic

  message = anthropic.Anthropic().messages.create(
      model="claude-opus-5-6",
      max_tokens=1024,
      messages=[{"role": "user", "content": "Hello, Claude"}],
  )
  print(message)
  ```
</CodeGroup>

```json Output
{
  "id": "msg_01XFDUDYJgAACzvnptvVoYEL",
  "type": "message",
  "role": "assistant",
  "content": [
    {
      "type": "text",
      "text": "Hello!"
    }
  ],
  "model": "claude-opus-5-6",
  "stop_reason": "end_turn",
  "stop_sequence": null,
  "usage": {
    "input_tokens": 12,
    "output_tokens": 6
  }
}
```

### Multiple conversational turns

By default, the Messages API is stateless, so you send the full conversation history with each request. To continue a conversation, add two messages to `messages`:

1. An `assistant` message with the response’s `content` array, unchanged. During tool use, its `thinking` and `tool_use` blocks must go back as they came.
2. The next `user` message.

You can also write `assistant` messages yourself, as the following example does. If you put one last in `messages`, it [prefills Claude’s response](https://platform.claude.com/docs/en/claude_api_primer#putting-words-in-claudes-mouth). In a request, `content` can be a string or an array of blocks.

<CodeGroup exclude="shell:cURL, typescript, csharp, go, java, php, ruby">
  ```bash CLI
  ant messages create <<'YAML'
  model: claude-opus-5-6
  max_tokens: 1024
  messages:
    - role: user
      content: Hello, Claude
    - role: assistant
      content: Hello!
    - role: user
      content: Can you describe LLMs to me?
  YAML
  ```

  ```python Python
  import anthropic

  message = anthropic.Anthropic().messages.create(
      model="claude-opus-5-6",
      max_tokens=1024,
      messages=[
          {"role": "user", "content": "Hello, Claude"},
          {"role": "assistant", "content": "Hello!"},
          {"role": "user", "content": "Can you describe LLMs to me?"},
      ],
  )
  print(message)
  ```
</CodeGroup>

After you send a request, keep its `system`, `tools`, and messages unchanged for the rest of the conversation. Otherwise, sending `thinking` blocks back to a [model with preserved thinking](https://platform.claude.com/docs/en/build-with-claude/preserved-thinking/prefix-checks#outcomes) can return a 400 error.
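
One way to keep earlier messages unchanged is to build each new history from a copy of the previous one. The following minimal sketch assumes that the response is a parsed JSON `dict`. The `continue_conversation` helper is hypothetical, not part of the SDK.

```python
import copy


def continue_conversation(messages, response, next_user_content):
    """Return a new history with the response and the next user turn appended."""
    # Hypothetical helper. Assumes `response` is the response body as a dict.
    return [
        *copy.deepcopy(messages),  # Earlier messages stay exactly as sent
        {"role": "assistant", "content": copy.deepcopy(response["content"])},
        {"role": "user", "content": next_user_content},
    ]


history = [{"role": "user", "content": "Hello, Claude"}]
response = {"content": [{"type": "text", "text": "Hello!"}]}

history = continue_conversation(history, response, "Can you describe LLMs to me?")
print([message["role"] for message in history])  # ['user', 'assistant', 'user']
```

Because the helper copies the whole `content` array, any `thinking` and `tool_use` blocks go back as they came.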

With [message threads](https://platform.claude.com/docs/en/build-with-claude/message-threads), in beta, the API can keep the conversation so that each later request sends only the new messages. A thread is best-effort and short-lived. Plan for it to expire 5 minutes after the last response that the API stored. The API deletes every thread no more than 1 hour after its last use. Keep your own copy of the conversation. If a later request returns a 404 error with `error.details.error_code` set to `thread_not_found`, send the full conversation again and start a new thread.
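
The fallback for an expired thread can be sketched as follows. Only the 404 status and the `thread_not_found` code come from this page. The `RequestError` class and the `send_to_thread` and `start_thread` callables are hypothetical stand-ins for your own request code.

```python
class RequestError(Exception):
    """Hypothetical error type that carries the HTTP status and the error body."""

    def __init__(self, status, body):
        super().__init__(f"HTTP {status}")
        self.status = status
        self.body = body


def is_thread_not_found(error):
    details = error.body.get("error", {}).get("details") or {}
    return error.status == 404 and details.get("error_code") == "thread_not_found"


def send_turn(history, new_messages, send_to_thread, start_thread):
    """Send only the new messages, or the full conversation if the thread is gone."""
    try:
        return send_to_thread(new_messages)
    except RequestError as error:
        if not is_thread_not_found(error):
            raise  # Any other error needs separate handling
        # The thread expired, so rebuild it from the local copy
        return start_thread(history + new_messages)


def expired_thread(messages):
    # Hypothetical stub that simulates an expired thread
    body = {"error": {"details": {"error_code": "thread_not_found"}}}
    raise RequestError(404, body)


history = [
    {"role": "user", "content": "Hello, Claude"},
    {"role": "assistant", "content": "Hello!"},
]
new = [{"role": "user", "content": "Can you describe LLMs to me?"}]

# `len` stands in for `start_thread` to show how many messages get resent
print(send_turn(history, new, expired_thread, len))  # 3
```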

### Prefilling Claude’s response

A prefill is text that you write in an `assistant` message and put last in `messages`. An `assistant` message anywhere else in `messages` isn’t a prefill. Claude continues the prefilled text, and the response holds only the continuation.

Use a prefill to set how a response starts, for example, to start it in a fixed format or to skip a preamble.

Whether the API accepts a prefill depends on the model:

* **Claude 4.5 and earlier models:** The API accepts a prefill unless the model is retired on the platform that you use. All requests to a retired model fail. To check a model’s status, see [Model deprecations](https://platform.claude.com/docs/en/about-claude/model-deprecations).
* **All other models:** The API returns a 400 error (see the [Prefill not supported](https://platform.claude.com/docs/en/api/errors#prefill-not-supported) section of the Claude API errors page). Use one of the [alternatives to a prefill](https://platform.claude.com/docs/en/claude_api_primer#alternatives-to-a-prefill) instead.

Claude Opus 4.5 is deprecated on [Anthropic-operated platforms](https://platform.claude.com/docs/en/about-claude/model-deprecations#overview). Claude Sonnet 4.5 is retired on the same platforms. For retirement dates and recommended replacements, see [Deprecation history](https://platform.claude.com/docs/en/about-claude/model-deprecations#deprecation-history) on the Model deprecations page. [Partner-operated platforms](https://platform.claude.com/docs/en/about-claude/model-deprecations#overview) set their own retirement schedules.

The recommended replacements for Claude Opus 4.5 and Claude Sonnet 4.5 don’t accept a prefill.

The following example runs on Claude Opus 4.5 and sets the format of a multiple-choice answer. The prefill, `The answer is (`, ends right before the answer’s letter so that Claude writes the letter first. Because the answer is one letter, the example also sets `max_tokens` to `1`. For a longer answer, set a higher `max_tokens`.

<CodeGroup exclude="shell:cURL, typescript, csharp, go, java, php, ruby">
  ```bash CLI
  ant messages create \
    --model claude-opus-4-5-20251101 \
    --max-tokens 1 \
    --message '{role: user, content: "What is Latin for ant? (A) Apoidea, (B) Rhopalocera, (C) Formicidae"}' \
    --message '{role: assistant, content: "The answer is ("}'
  ```

  ```python Python
  import anthropic

  message = anthropic.Anthropic().messages.create(
      model="claude-opus-4-5-20251101",
      max_tokens=1,
      messages=[
          {
              "role": "user",
              "content": "What is Latin for ant? (A) Apoidea, (B) Rhopalocera, (C) Formicidae",
          },
          {"role": "assistant", "content": "The answer is ("},
      ],
  )
  print(message)
  ```
</CodeGroup>

```json Output
{
  "id": "msg_01Q8Faay6S7QPTvEUUQARt7h",
  "type": "message",
  "role": "assistant",
  "content": [
    {
      "type": "text",
      "text": "C"
    }
  ],
  "model": "claude-opus-4-5-20251101",
  "stop_reason": "max_tokens",
  "stop_sequence": null,
  "usage": {
    "input_tokens": 42,
    "output_tokens": 1
  }
}
```

Note two fields in this response:

* **`text`:** The value is `C`. It holds only the continuation, not the prefill.
* **`stop_reason`:** The value is `max_tokens` because the example ends the response after one token.

To get the full text, `The answer is (C`, join the prefill and the `text` value in your code.
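
A minimal sketch of that join, assuming the response is a parsed JSON `dict`. The `join_prefill` helper is hypothetical.

```python
def join_prefill(prefill, response):
    """Return the prefill followed by the text that Claude added."""
    # Hypothetical helper. The response holds only the continuation.
    continuation = "".join(
        block["text"] for block in response["content"] if block["type"] == "text"
    )
    return prefill + continuation


response = {"content": [{"type": "text", "text": "C"}], "stop_reason": "max_tokens"}
print(join_prefill("The answer is (", response))  # The answer is (C
```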

On Claude 4.5 and earlier models, these limits apply to a prefill:

* **Whitespace:** If the prefill ends with whitespace, the API returns a 400 error.
* **Structured outputs:** If the request also sets `output_config.format`, the API returns a 400 error (see the [Feature compatibility](https://platform.claude.com/docs/en/build-with-claude/structured-outputs#feature-compatibility) section of the Structured outputs page).
* **[Extended thinking](https://platform.claude.com/docs/en/build-with-claude/extended-thinking):** If the request also sets `thinking.type` to `enabled`, the prefill causes no error. The API treats thinking as off, so the response has no `thinking` block.

The `message` in each 400 error says what caused it.
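
You can catch the two 400 cases before you send the request. The following sketch assumes that the request body is a `dict`. The `prefill_problems` helper and its messages are hypothetical, and it doesn’t check whether the model accepts a prefill at all.

```python
def prefill_problems(request):
    """List the reasons that a prefilled request would return a 400 error."""
    # Hypothetical helper that covers only the whitespace and format limits
    last = request["messages"][-1]
    if last["role"] != "assistant":
        return []  # Not a prefill

    content = last["content"]
    if isinstance(content, str):
        text = content
    else:
        text = "".join(block["text"] for block in content if block["type"] == "text")

    problems = []
    if text != text.rstrip():
        problems.append("prefill ends with whitespace")
    if "format" in request.get("output_config", {}):
        problems.append("prefill combined with output_config.format")
    return problems


request = {
    "messages": [
        {"role": "user", "content": "What is Latin for ant?"},
        {"role": "assistant", "content": "The answer is "},
    ]
}
print(prefill_problems(request))  # ['prefill ends with whitespace']
```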

#### Alternatives to a prefill

In place of a prefill, end `messages` with a `user` message. Then, choose an approach by what you want from the response:

* **JSON that follows a schema:** Use [structured outputs](https://platform.claude.com/docs/en/build-with-claude/structured-outputs), which make the response follow the schema. With an `enum` in the schema, they also limit a value to fixed options, apart from [capitalization on Claude 5.5 and earlier models](https://platform.claude.com/docs/en/build-with-claude/structured-outputs/earlier-models#enum-value-casing).
* **Another output format:** Describe the format in the system prompt, which is the request’s [`system` field](https://platform.claude.com/docs/en/api/messages/create#create.system).
* **No preamble:** Ask in the system prompt for a direct answer.
* **A continuation, fewer refusals, or a consistent role:** See the [Migrating away from prefilled responses](https://platform.claude.com/docs/en/build-with-claude/prompt-engineering/claude-prompting-best-practices#migrating-away-from-prefilled-responses) section of the Prompting best practices page.

Unlike a prefill, a system prompt instruction doesn’t guarantee how the response starts, so check the response’s text in your code.

To move the multiple-choice example to a model that doesn’t accept a prefill, follow these steps:

1. Change the model and remove the `assistant` message.
2. Ask in the system prompt for only the answer’s letter.
3. Set `max_tokens` high enough for the whole response. On [models where thinking is always on or on by default](https://platform.claude.com/docs/en/claude_api_primer#thinking), thinking tokens also count toward `max_tokens`.
4. Read the letter from the response’s `text` block. This block can follow a `thinking` block. Don’t join the letter to the prefill.

For these steps as a request in code, see [Using the Messages API](https://platform.claude.com/docs/en/build-with-claude/working-with-messages#alternatives-to-a-prefill).
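
The same steps can also be sketched as a rewrite of the request body plus a check on the response. The helper names, the system prompt wording, the `max_tokens` value, and the accepted answer pattern are assumptions. The sketch also assumes that the original request has no system prompt to preserve.

```python
import re


def remove_prefill(request, model, max_tokens=1024):
    """Return a copy of the request that asks for the letter without a prefill."""
    # Hypothetical helper. Replaces any existing system prompt.
    messages = list(request["messages"])
    if messages[-1]["role"] == "assistant":
        messages.pop()
    return {
        **request,
        "model": model,
        "max_tokens": max_tokens,  # Leaves room for thinking tokens
        "system": "Answer with only the letter of the correct option.",
        "messages": messages,
    }


def read_letter(response):
    """Return the answer's letter, or None if the text has another shape."""
    # Select by type, because a thinking block can come first
    text = next((b["text"] for b in response["content"] if b["type"] == "text"), "")
    match = re.fullmatch(r"\(?([A-C])\)?\.?", text.strip())
    return match.group(1) if match else None


response = {
    "content": [
        {"type": "thinking", "thinking": ""},
        {"type": "text", "text": "(C)"},
    ]
}
print(read_letter(response))  # C
```

A `None` result means that Claude didn’t follow the instruction, so your code can retry or handle the text another way.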

### Vision

Claude can read both text and images in a request. An image’s `source` can have the `base64` or `url` type. The supported media types are `image/jpeg`, `image/png`, `image/gif`, and `image/webp`.

<CodeGroup exclude="shell:cURL, typescript, csharp, go, java, php, ruby">
  ```bash CLI
  # Option 1: base64-encoded image (@ prefix auto-encodes binary files as base64)
  curl -sSo vision-example.jpg \
    https://platform.claude.com/docs/images/vision-example.jpg

  ant messages create <<'YAML'
  model: claude-opus-5-6
  max_tokens: 1024
  messages:
    - role: user
      content:
        - type: image
          source:
            type: base64
            media_type: image/jpeg
            data: "@./vision-example.jpg"
        - type: text
          text: What is in the above image?
  YAML

  # Option 2: URL-referenced image
  ant messages create <<'YAML'
  model: claude-opus-5-6
  max_tokens: 1024
  messages:
    - role: user
      content:
        - type: image
          source:
            type: url
            url: https://platform.claude.com/docs/images/vision-example.jpg
        - type: text
          text: What is in the above image?
  YAML
  ```

  ```python Python
  import anthropic
  import base64
  import httpx2

  # Option 1: base64-encoded image
  image_url = "https://platform.claude.com/docs/images/vision-example.jpg"
  image_media_type = "image/jpeg"
  image_data = base64.standard_b64encode(httpx2.get(image_url).content).decode("utf-8")

  message = anthropic.Anthropic().messages.create(
      model="claude-opus-5-6",
      max_tokens=1024,
      messages=[
          {
              "role": "user",
              "content": [
                  {
                      "type": "image",
                      "source": {
                          "type": "base64",
                          "media_type": image_media_type,
                          "data": image_data,
                      },
                  },
                  {"type": "text", "text": "What is in the above image?"},
              ],
          }
      ],
  )
  print(next(block.text for block in message.content if block.type == "text"))

  # Option 2: URL-referenced image
  message_from_url = anthropic.Anthropic().messages.create(
      model="claude-opus-5-6",
      max_tokens=1024,
      messages=[
          {
              "role": "user",
              "content": [
                  {
                      "type": "image",
                      "source": {
                          "type": "url",
                          "url": "https://platform.claude.com/docs/images/vision-example.jpg",
                      },
                  },
                  {"type": "text", "text": "What is in the above image?"},
              ],
          }
      ],
  )
  print(next(block.text for block in message_from_url.content if block.type == "text"))
  ```
</CodeGroup>
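
If you send many images, a small helper can build the `base64` block and reject unsupported media types early. The `image_block` helper in this sketch is hypothetical, and the sample bytes are a placeholder, not a real image.

```python
import base64

SUPPORTED_MEDIA_TYPES = {"image/jpeg", "image/png", "image/gif", "image/webp"}


def image_block(data, media_type):
    """Build a base64 image content block from raw bytes."""
    # Hypothetical helper. It trusts the caller to pass the correct media type.
    if media_type not in SUPPORTED_MEDIA_TYPES:
        raise ValueError(f"Unsupported media type: {media_type}")
    return {
        "type": "image",
        "source": {
            "type": "base64",
            "media_type": media_type,
            "data": base64.standard_b64encode(data).decode("utf-8"),
        },
    }


content = [
    image_block(b"placeholder bytes", "image/png"),
    {"type": "text", "text": "What is in the above image?"},
]
print(content[0]["source"]["media_type"])  # image/png
```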

## Thinking

Thinking lets Claude reason through a task, which can help with very hard tasks. With [adaptive thinking](https://platform.claude.com/docs/en/build-with-claude/thinking) (`thinking: {"type": "adaptive"}`), Claude determines when and how much to think.

In this mode, you steer thinking depth with the [`effort` parameter](https://platform.claude.com/docs/en/build-with-claude/effort), not a token budget. Set it in `output_config`, for example, `output_config: {"effort": "medium"}`. From least to most thinking, the levels are `low`, `medium`, `high`, `xhigh`, and `max`. The Effort page lists the [models that support `max` and `xhigh`](https://platform.claude.com/docs/en/build-with-claude/effort#models-that-support-max-and-xhigh).
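
The following sketch shows where the two settings go in a request body. The `adaptive_request` helper and its defaults are hypothetical. It checks only the level’s name, not whether the model supports that level.

```python
EFFORT_LEVELS = ("low", "medium", "high", "xhigh", "max")  # Least to most thinking


def adaptive_request(model, prompt, effort="medium", max_tokens=16000):
    """Build a request body that uses adaptive thinking at the given effort."""
    # Hypothetical helper. The default values are assumptions.
    if effort not in EFFORT_LEVELS:
        raise ValueError(f"Unknown effort level: {effort}")
    return {
        "model": model,
        "max_tokens": max_tokens,
        "thinking": {"type": "adaptive"},
        "output_config": {"effort": effort},  # Effort goes here, not in `thinking`
        "messages": [{"role": "user", "content": prompt}],
    }


request = adaptive_request("claude-opus-5-6", "Hello, Claude", effort="low")
print(request["output_config"])  # {'effort': 'low'}
```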

Depending on the model, thinking is always on, on by default, or off by default.

**Always on:** The following models use adaptive thinking, and you can’t turn it off:

* Claude Fable 5.2 (`claude-fable-5-2`)
* Claude Mythos 5.2 (`claude-mythos-5-2`)
* Claude Opus 5.6 (`claude-opus-5-6`)
* Claude Opus 5.5 (`claude-opus-5-5`)
* Claude Sonnet 5.6 (`claude-sonnet-5-6`)
* Claude Fable 5.1 (`claude-fable-5-1`)
* Claude Mythos 5.1 (`claude-mythos-5-1`)
* Claude Fable 5 (`claude-fable-5`)
* Claude Mythos 5 (`claude-mythos-5`)

**On by default:** The following models use adaptive thinking when you omit the `thinking` parameter:

* Claude Sonnet 5.5 (`claude-sonnet-5-5`): To turn off up-front thinking, which comes ahead of the response, send `thinking: {"type": "between_tools"}` at `high` effort or below. The `between_tools` type takes no other field. The `disabled` type returns a 400 error.
* Claude Haiku 5.5 (`claude-haiku-5-5`) and Claude Opus 5 (`claude-opus-5`): To turn off thinking, send `thinking: {"type": "disabled"}` at `high` effort or below.
* Claude Sonnet 5 (`claude-sonnet-5`): To turn off thinking, send `thinking: {"type": "disabled"}`.

**Off by default:** The following models think only when you set `thinking`:

* Claude Opus 4.8 (`claude-opus-4-8`) and Claude Opus 4.7 (`claude-opus-4-7`): adaptive thinking only
* Claude Opus 4.6 (`claude-opus-4-6`) and Claude Sonnet 4.6 (`claude-sonnet-4-6`): adaptive thinking or legacy [manual extended thinking](https://platform.claude.com/docs/en/claude_api_primer#how-thinking-works)
* Claude Opus 4.5 (`claude-opus-4-5-20251101`, [deprecated on Anthropic-operated platforms](https://platform.claude.com/docs/en/about-claude/model-deprecations#overview)): manual extended thinking only
* Claude Sonnet 4.5 (retired, except on [Amazon Bedrock (`bedrock-runtime`)](https://platform.claude.com/docs/en/build-with-claude/claude-on-amazon-bedrock-legacy#api-model-ids)): manual extended thinking only
* Claude Haiku 4.5 (`claude-haiku-4-5-20251001`): manual extended thinking only

For what each model, including Claude Mythos Preview, does with each `thinking` value, see [Thinking types by model](https://platform.claude.com/docs/en/build-with-claude/thinking/reference/configuration#thinking-types-by-model) in Thinking configuration.
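
The three groups above can be sketched as a lookup that returns the `thinking` value for the least thinking a model allows. The `thinking_off` helper is hypothetical, and it covers only the model IDs listed on this page.

```python
ALWAYS_ON = {
    "claude-fable-5-2", "claude-mythos-5-2", "claude-opus-5-6", "claude-opus-5-5",
    "claude-sonnet-5-6", "claude-fable-5-1", "claude-mythos-5-1",
    "claude-fable-5", "claude-mythos-5",
}
# On by default, and the off setting requires `high` effort or below
EFFORT_CAPPED = {
    "claude-sonnet-5-5": "between_tools",  # Turns off only up-front thinking
    "claude-haiku-5-5": "disabled",
    "claude-opus-5": "disabled",
}
OFF_BY_DEFAULT = {
    "claude-opus-4-8", "claude-opus-4-7", "claude-opus-4-6", "claude-sonnet-4-6",
    "claude-opus-4-5-20251101", "claude-haiku-4-5-20251001",
}


def thinking_off(model, effort="high"):
    """Return the `thinking` value to send, or None to omit the parameter."""
    # Hypothetical helper built from the lists on this page
    if model in ALWAYS_ON:
        raise ValueError(f"Thinking is always on for {model}")
    if model in EFFORT_CAPPED:
        if effort in ("xhigh", "max"):
            raise ValueError(f"Use high effort or below with {model}")
        return {"type": EFFORT_CAPPED[model]}
    if model == "claude-sonnet-5":
        return {"type": "disabled"}
    if model in OFF_BY_DEFAULT:
        return None
    raise ValueError(f"Model not covered by this sketch: {model}")


print(thinking_off("claude-sonnet-5-5"))  # {'type': 'between_tools'}
```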

<Note>
  On Claude 4.7 and later models, manual extended thinking (`type: enabled` with a `budget_tokens` value) is not supported and returns a 400 error. Use [adaptive thinking](https://platform.claude.com/docs/en/build-with-claude/thinking) (`type: adaptive`) instead.
</Note>

### How thinking works

When thinking is on, the API response can include `thinking` content blocks before its `text` content blocks. With adaptive thinking, Claude can skip thinking for a request that doesn’t need it, and the response then has no `thinking` block. For this reason, select blocks by `type`, not by position.

The `display` field of the `thinking` parameter sets what each `thinking` block returns. You can set it with `type: "adaptive"` or `type: "enabled"`:

* `"summarized"`: The block’s `thinking` field holds a summary of the thinking. This is the default on Claude 4.6 and earlier models.
* `"omitted"`: The block’s `thinking` field is empty. This is the default on Claude 4.7 and later models and Claude Mythos Preview. Even when the field is empty, pass the block back.

The following example sets `display: "summarized"`.

<CodeGroup exclude="shell:cURL, typescript, csharp, go, java, php, ruby">
  ```bash CLI
  ant messages create <<'YAML'
  model: claude-opus-5-6
  max_tokens: 16000
  thinking:
    type: adaptive
    display: summarized
  messages:
    - role: user
      content: Plan a no-downtime move of a 2 TB orders table.
  YAML
  ```

  ```python Python
  import anthropic

  client = anthropic.Anthropic()

  response = client.messages.create(
      model="claude-opus-5-6",
      max_tokens=16000,
      thinking={"type": "adaptive", "display": "summarized"},
      messages=[
          {
              "role": "user",
              "content": "Plan a no-downtime move of a 2 TB orders table.",
          }
      ],
  )

  # The response contains summarized thinking blocks and text blocks
  for block in response.content:
      match block.type:
          case "thinking":
              print(f"\nThinking summary: {block.thinking}")
          case "text":
              print(f"\nResponse: {block.text}")
  ```
</CodeGroup>

Manual extended thinking (`thinking: {"type": "enabled", "budget_tokens": N}`) is the legacy mechanism. `budget_tokens` sets a target for how many tokens Claude uses for thinking, not a strict cap:

* The budget applies to the full thinking, not to the summary that the response returns.
* `budget_tokens` must be less than `max_tokens`, which leaves room for the response, unless you use [interleaved thinking](https://platform.claude.com/docs/en/claude_api_primer#interleaved-thinking).
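
The budget rule can be checked before you send the request. The `manual_thinking` helper in this sketch is hypothetical, and it checks only the relationship between `budget_tokens` and `max_tokens`.

```python
def manual_thinking(budget_tokens, max_tokens, interleaved=False):
    """Build the `thinking` value for manual extended thinking."""
    # Hypothetical helper. Only interleaved thinking lifts the max_tokens limit.
    if not interleaved and budget_tokens >= max_tokens:
        raise ValueError("budget_tokens must be less than max_tokens")
    return {"type": "enabled", "budget_tokens": budget_tokens}


print(manual_thinking(10000, 16000))  # {'type': 'enabled', 'budget_tokens': 10000}
```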

## Thinking with tool use

You can use thinking with tool use, which lets Claude reason about which tool to call and how to process the results.

Two limitations apply:

1. **Tool choice limitation:** With manual extended thinking (`thinking: {"type": "enabled"}`), only `tool_choice: {"type": "auto"}` (default) or `tool_choice: {"type": "none"}` is supported. Adaptive thinking accepts forced tool use, except on the models listed under [Forcing tool use](https://platform.claude.com/docs/en/claude_api_primer#forcing-tool-use). Where it’s accepted, a forced tool call skips thinking: the response starts with the tool call and has no `thinking` block.
2. **Preserving thinking blocks:** During tool use, you must pass the last `assistant` message’s `thinking` blocks back to the API unchanged.

### Preserving thinking blocks

To preserve any `thinking` blocks, send the response’s whole `content` array back with the tool result:

<CodeGroup exclude="shell:cURL, shell:CLI, typescript, csharp, go, java, php, ruby">
  ```python Python
  import anthropic

  client = anthropic.Anthropic()

  weather_tool = {
      "name": "get_weather",
      "description": "Get the current weather for a location.",
      "input_schema": {
          "type": "object",
          "properties": {"location": {"type": "string", "description": "The city name."}},
          "required": ["location"],
      },
  }

  weather_data = {"temperature": 72}

  # First request: Claude calls the tool, and might think first
  response = client.messages.create(
      model="claude-opus-5-6",
      max_tokens=16000,
      thinking={"type": "adaptive", "display": "summarized"},
      tools=[weather_tool],
      messages=[{"role": "user", "content": "What's the weather in Paris?"}],
  )

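  # Build one tool_result block for each tool_use block in the response
  tool_results = [
      {
          "type": "tool_result",
          "tool_use_id": block.id,
          "content": f"Current temperature: {weather_data['temperature']}°F",
      }
      for block in response.content
      if block.type == "tool_use"
  ]

  # Claude might answer without calling the tool, which leaves nothing to send
  if not tool_results:
      raise RuntimeError("Claude answered without calling the tool")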

  # Second request: send the response back with the tool results
  continuation = client.messages.create(
      model="claude-opus-5-6",
      max_tokens=16000,
      thinking={"type": "adaptive", "display": "summarized"},
      tools=[weather_tool],
      messages=[
          {"role": "user", "content": "What's the weather in Paris?"},
          # Pass the content back unchanged, including any thinking blocks
          {"role": "assistant", "content": response.content},
          {"role": "user", "content": tool_results},
      ],
  )

  for block in continuation.content:
      if block.type == "text":
          print(block.text)
  ```
</CodeGroup>

### Interleaved thinking

Interleaved thinking lets Claude think between tool calls and reason about each tool result before the next step.

With [adaptive thinking](https://platform.claude.com/docs/en/build-with-claude/thinking), interleaved thinking is automatic. On Claude Opus 4.6, only adaptive thinking interleaves.

With manual extended thinking, add the `interleaved-thinking-2025-05-14` [beta header](https://platform.claude.com/docs/en/api/beta-headers) to your request. This works on Claude Sonnet 4.6, Claude Opus 4.5, Claude Sonnet 4.5, and Claude Haiku 4.5. On Claude Sonnet 4.6, the header is deprecated. The following example sends the header:

<CodeGroup exclude="shell:cURL, typescript, csharp, go, java, php, ruby">
  ```bash CLI
  ant beta:messages create --beta interleaved-thinking-2025-05-14 <<'YAML'
  model: claude-sonnet-4-6
  max_tokens: 16000
  thinking:
    type: enabled
    budget_tokens: 10000
  tools:
    - name: calculator
      description: Perform arithmetic calculations.
      input_schema:
        type: object
        properties:
          expression:
            type: string
            description: The math expression to evaluate.
        required:
          - expression
    - name: database_query
      description: Query the product database.
      input_schema:
        type: object
        properties:
          query:
            type: string
            description: The database query.
        required:
          - query
  messages:
    - role: user
      content: "What's the total revenue if we sold 150 units of product A at $50 each?"
  YAML
  ```

  ```python Python
  import anthropic

  client = anthropic.Anthropic()

  calculator_tool = {
      "name": "calculator",
      "description": "Perform arithmetic calculations.",
      "input_schema": {
          "type": "object",
          "properties": {
              "expression": {
                  "type": "string",
                  "description": "The math expression to evaluate.",
              }
          },
          "required": ["expression"],
      },
  }

  database_tool = {
      "name": "database_query",
      "description": "Query the product database.",
      "input_schema": {
          "type": "object",
          "properties": {
              "query": {"type": "string", "description": "The database query."}
          },
          "required": ["query"],
      },
  }

  response = client.beta.messages.create(
      model="claude-sonnet-4-6",
      max_tokens=16000,
      thinking={"type": "enabled", "budget_tokens": 10000},
      tools=[calculator_tool, database_tool],
      messages=[
          {
              "role": "user",
              "content": "What's the total revenue if we sold 150 units of product A at $50 each?",
          }
      ],
      betas=["interleaved-thinking-2025-05-14"],
  )

  for block in response.content:
      match block.type:
          case "thinking":
              print(f"Thinking: {block.thinking}")
          case "tool_use":
              print(f"Tool call: {block.name}({block.input})")
          case "text":
              print(f"Response: {block.text}")
  ```
</CodeGroup>

With interleaved thinking, `budget_tokens` can exceed `max_tokens`, because the budget covers all thinking blocks within one assistant turn (a whole tool-use loop).

## Tool use

### Specifying client tools

Specify client tools in the request’s top-level `tools` parameter. Each tool definition includes:

| Parameter | Description |
| ----- | ----- |
| `name` | The name of the tool. Must match the regex `^[a-zA-Z0-9_-]{1,128}$`. |
| `description` | A detailed plain text description of what the tool does, when it should be used, and how it behaves. |
| `input_schema` | A [JSON Schema](https://json-schema.org/) object defining the expected parameters for the tool. |

```json
{
  "name": "get_weather",
  "description": "Get the current weather in a given location",
  "input_schema": {
    "type": "object",
    "properties": {
      "location": {
        "type": "string",
        "description": "The city and state, e.g. San Francisco, CA"
      },
      "unit": {
        "type": "string",
        "enum": ["celsius", "fahrenheit"],
        "description": "The unit of temperature, either 'celsius' or 'fahrenheit'"
      }
    },
    "required": ["location"]
  }
}
```
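
A local check can catch a malformed definition before the request goes out. The `check_tool` helper in this sketch is hypothetical. It checks the name pattern and the presence of the three fields, not whether `input_schema` is valid JSON Schema.

```python
import re

# Same pattern as the table. fullmatch anchors both ends of the name.
TOOL_NAME = re.compile(r"[a-zA-Z0-9_-]{1,128}")


def check_tool(tool):
    """List the problems found in a tool definition."""
    # Hypothetical helper with a deliberately narrow set of checks
    problems = [
        f"missing {field}"
        for field in ("name", "description", "input_schema")
        if field not in tool
    ]
    if "name" in tool and not TOOL_NAME.fullmatch(tool["name"]):
        problems.append("invalid name")
    return problems


print(check_tool({"name": "get weather", "input_schema": {"type": "object"}}))
# ['missing description', 'invalid name']
```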

### Best practices for tool definitions

**Provide extremely detailed descriptions.** This is the most important factor in tool performance. Your descriptions should explain every detail about the tool, including:

* What the tool does
* When it should be used (and when it shouldn’t)
* What each parameter means and how it affects the tool’s behavior
* Any important caveats or limitations

Example of a good tool description:

```json
{
  "name": "get_stock_price",
  "description": "Retrieves the current stock price for a given ticker symbol. The ticker symbol must be a valid symbol for a publicly traded company on a major US stock exchange like NYSE or NASDAQ. The tool will return the latest trade price in USD. It should be used when the user asks about the current or most recent price of a specific stock. It will not provide any other information about the stock or company.",
  "input_schema": {
    "type": "object",
    "properties": {
      "ticker": {
        "type": "string",
        "description": "The stock ticker symbol, e.g. AAPL for Apple Inc."
      }
    },
    "required": ["ticker"]
  }
}
```

**Consider using `input_examples` for complex tools.** For tools with nested objects, optional parameters, or format-sensitive inputs, add an `input_examples` field to the tool definition. It takes an array of example input objects, each valid against the tool’s `input_schema`. See the [Providing tool use examples](https://platform.claude.com/docs/en/agents-and-tools/tool-use/define-tools#providing-tool-use-examples) section of the Define tools page.
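
The following sketch adds `input_examples` to a weather tool and spot-checks each example. The example values and the `matches_schema` helper are hypothetical. The helper checks only required keys and `enum` values, so use a full JSON Schema validator for anything more.

```python
weather_tool = {
    "name": "get_weather",
    "description": "Get the current weather in a given location",
    "input_schema": {
        "type": "object",
        "properties": {
            "location": {"type": "string"},
            "unit": {"type": "string", "enum": ["celsius", "fahrenheit"]},
        },
        "required": ["location"],
    },
    # Hypothetical examples: one with the optional field and one without it
    "input_examples": [
        {"location": "San Francisco, CA", "unit": "fahrenheit"},
        {"location": "San Francisco, CA"},
    ],
}


def matches_schema(example, schema):
    """Check required keys and enum values only (hypothetical, partial check)."""
    if any(key not in example for key in schema.get("required", [])):
        return False
    for key, value in example.items():
        allowed = schema["properties"].get(key, {}).get("enum")
        if allowed is not None and value not in allowed:
            return False
    return True


schema = weather_tool["input_schema"]
print(all(matches_schema(e, schema) for e in weather_tool["input_examples"]))  # True
```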

## Controlling Claude’s output

### Forcing tool use

The `tool_choice` parameter controls whether Claude calls a tool. It has four types:

* `auto` (default) lets Claude determine whether to call a tool.
* `any` forces a call to one of the provided tools.
* `tool` forces a call to the tool that you name.
* `none` prevents tool calls.

The following models don’t accept forced calls, so `any` and `tool` return a 400 error:

* Claude Fable 5.2 and Claude Fable 5.1
* Claude Mythos 5.2 and Claude Mythos 5.1
* Claude Opus 5.6 and Claude Opus 5.5
* Claude Sonnet 5.6 and Claude Sonnet 5.5

On these models, leave `tool_choice` at `auto` and say in the prompt when to use the tool. Claude might still answer without calling it, so check the response for a `tool_use` block. To make each completed call match the tool’s `input_schema`, turn on [strict tool use](https://platform.claude.com/docs/en/agents-and-tools/tool-use/strict-tool-use) with `"strict": true` in the tool definition.

On a model that accepts forced calls, such as Claude Haiku 5.5, the following value forces a call to `get_weather`:

```json
{
  "tool_choice": { "type": "tool", "name": "get_weather" }
}
```

With manual extended thinking, you can’t force a call on any model (see [Thinking with tool use](https://platform.claude.com/docs/en/claude_api_primer#thinking-with-tool-use)). Use `auto`, and say in the prompt when to use the tool.
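
These rules can be sketched as a function that forces the call only where it’s accepted, plus a check for when it isn’t. Both helpers are hypothetical, and the model set mirrors the list on this page.

```python
NO_FORCED_CALLS = {
    "claude-fable-5-2", "claude-fable-5-1", "claude-mythos-5-2", "claude-mythos-5-1",
    "claude-opus-5-6", "claude-opus-5-5", "claude-sonnet-5-6", "claude-sonnet-5-5",
}


def choose_tool_choice(model, tool_name, thinking=None):
    """Force the named tool if the model and thinking mode accept it."""
    # Hypothetical helper. With `auto`, also name the tool in the prompt.
    manual_thinking = thinking is not None and thinking.get("type") == "enabled"
    if model in NO_FORCED_CALLS or manual_thinking:
        return {"type": "auto"}
    return {"type": "tool", "name": tool_name}


def called_tool(response, tool_name):
    """Return True if the response has a tool_use block for the named tool."""
    return any(
        block["type"] == "tool_use" and block["name"] == tool_name
        for block in response["content"]
    )


print(choose_tool_choice("claude-opus-5-6", "get_weather"))  # {'type': 'auto'}
```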

### JSON output

To get a response that follows a JSON schema, use [structured outputs](https://platform.claude.com/docs/en/build-with-claude/structured-outputs). Send the schema in `output_config.format`:

```json
{
  "output_config": {
    "format": {
      "type": "json_schema",
      "schema": {
        "type": "object",
        "properties": { "city": { "type": "string" } },
        "required": ["city"],
        "additionalProperties": false
      }
    }
  }
}
```

When `stop_reason` is `end_turn`, read the JSON from the response’s last `text` block. With another stop reason, the [JSON can be missing or incomplete](https://platform.claude.com/docs/en/build-with-claude/structured-outputs/troubleshooting).
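
A minimal sketch of that read, assuming the response is a parsed JSON `dict`. The `read_json_output` helper and the sample response are hypothetical.

```python
import json


def read_json_output(response):
    """Parse the JSON in the last text block of a completed response."""
    # Hypothetical helper. Other stop reasons can leave the JSON incomplete.
    if response["stop_reason"] != "end_turn":
        raise ValueError(f"Unexpected stop reason: {response['stop_reason']}")
    texts = [block["text"] for block in response["content"] if block["type"] == "text"]
    if not texts:
        raise ValueError("The response has no text block")
    return json.loads(texts[-1])


response = {
    "stop_reason": "end_turn",
    "content": [
        {"type": "thinking", "thinking": ""},
        {"type": "text", "text": '{"city": "Paris"}'},
    ],
}
print(read_json_output(response))  # {'city': 'Paris'}
```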

### Parallel tool use

By default, Claude might call several tools in one response, which then has several `tool_use` blocks. To turn off parallel tool use, set `disable_parallel_tool_use: true` inside `tool_choice`. With the `auto` type, Claude then calls at most one tool in each response:

```json
{
  "tool_choice": { "type": "auto", "disable_parallel_tool_use": true }
}
```

## Handling tool use and tool result content blocks

### Handling results from client tools

When Claude calls a client tool, the response has a `stop_reason` of `tool_use` and one or more `tool_use` content blocks. Each block includes:

* `id`: A unique identifier for this particular tool use block
* `name`: The name of the tool being used
* `input`: An object containing the input being passed to the tool

```json
{
  "role": "assistant",
  "content": [
    {
      "type": "tool_use",
      "id": "toolu_01A09q90qw90lq917835lq9",
      "name": "get_weather",
      "input": { "location": "San Francisco, CA" }
    }
  ]
}
```

When you receive a tool use response, follow these steps:

1. Extract the `name`, `id`, and `input` from each `tool_use` block.

2. Run the code that implements the named tool, and pass it the `input`.

3. Continue the conversation in a new request. Add two messages to `messages`:

   1. An `assistant` message with the response’s `content`, unchanged.
   2. A `user` message with a `tool_result` for each `tool_use` block.

The `user` message looks like this:

```json
{
  "role": "user",
  "content": [
    {
      "type": "tool_result",
      "tool_use_id": "toolu_01A09q90qw90lq917835lq9",
      "content": "15 degrees"
    }
  ]
}
```
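
The three steps can be sketched as one function, assuming dictionaries for the messages and the response. The `get_weather` stub, the `TOOLS` table, and `next_messages` are hypothetical names, and each tool is assumed to return a string:

```python
def get_weather(location: str) -> str:
    """Hypothetical stub that stands in for a real weather lookup."""
    return "15 degrees"


TOOLS = {"get_weather": get_weather}  # Hypothetical map from tool name to function.


def next_messages(messages: list, response: dict) -> list:
    """Hypothetical helper: build the messages list for the follow-up request."""
    results = []
    for block in response["content"]:
        if block["type"] != "tool_use":
            continue
        output = TOOLS[block["name"]](**block["input"])
        # tool_use_id links the result to the call that asked for it.
        results.append(
            {"type": "tool_result", "tool_use_id": block["id"], "content": output}
        )
    return messages + [
        {"role": "assistant", "content": response["content"]},  # Unchanged content.
        {"role": "user", "content": results},  # All results in one user message.
    ]


history = [{"role": "user", "content": "What is the weather in San Francisco?"}]
response = {
    "stop_reason": "tool_use",
    "content": [
        {
            "type": "tool_use",
            "id": "toolu_01A09q90qw90lq917835lq9",
            "name": "get_weather",
            "input": {"location": "San Francisco, CA"},
        }
    ],
}
messages = next_messages(history, response)
print([message["role"] for message in messages])  # ['user', 'assistant', 'user']
```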

### Handling the `max_tokens` stop reason

If Claude’s response hits the `max_tokens` limit during tool use, the tool call can be incomplete. Retry the request with a higher `max_tokens` value.
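
One way to sketch the retry, assuming `send` is a hypothetical function that posts a request dictionary and returns the parsed response. Doubling the value, the 8192 cap, and treating a trailing `tool_use` block as the sign of a cut-off call are all assumptions:

```python
def send_with_retry(send, request: dict, cap: int = 8192) -> dict:
    """Hypothetical helper: retry with more tokens when a tool call is cut off."""
    while True:
        response = send(request)
        content = response["content"]
        # Assumption: a cut-off tool call leaves a tool_use block last.
        cut_off = (
            response["stop_reason"] == "max_tokens"
            and bool(content)
            and content[-1]["type"] == "tool_use"
        )
        if not cut_off or request["max_tokens"] >= cap:
            return response
        # Double max_tokens (an arbitrary choice) without going over the cap.
        request = {**request, "max_tokens": min(request["max_tokens"] * 2, cap)}


attempts = []


def fake_send(request: dict) -> dict:
    """Hypothetical stand-in for the API: the call fits at 2048 tokens or more."""
    attempts.append(request["max_tokens"])
    reason = "tool_use" if request["max_tokens"] >= 2048 else "max_tokens"
    return {"stop_reason": reason, "content": [{"type": "tool_use"}]}


final = send_with_retry(fake_send, {"max_tokens": 1024, "messages": []})
print(final["stop_reason"], attempts)  # tool_use [1024, 2048]
```

The cap keeps the loop from retrying forever when a call never fits.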

### Handling the `pause_turn` stop reason

When you use server tools such as web search, the API might return a `pause_turn` stop reason. To continue, send a new request that adds the paused response’s `content`, unchanged, to `messages` as an `assistant` message.
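
A minimal sketch of that continuation, assuming `send` is a hypothetical function that posts a request dictionary and returns the parsed response. The limit of five continuations is an arbitrary assumption:

```python
def run_until_done(send, request: dict, max_continuations: int = 5) -> dict:
    """Hypothetical helper: resend while the turn is paused."""
    response = send(request)
    for _ in range(max_continuations):
        if response["stop_reason"] != "pause_turn":
            break
        # Pass the paused content back unchanged, with no new user message.
        paused = {"role": "assistant", "content": response["content"]}
        request = {**request, "messages": request["messages"] + [paused]}
        response = send(request)
    return response


# Hypothetical replies: one pause, then a finished turn.
replies = iter([
    {"stop_reason": "pause_turn", "content": [{"type": "text", "text": "Searching."}]},
    {"stop_reason": "end_turn", "content": [{"type": "text", "text": "Done."}]},
])
sent = []


def fake_send(request: dict) -> dict:
    """Hypothetical stand-in for the API that records each request."""
    sent.append(request)
    return next(replies)


final = run_until_done(fake_send, {"messages": [{"role": "user", "content": "Search"}]})
print(final["stop_reason"], len(sent))  # end_turn 2
```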

## Troubleshooting errors

### Tool execution error

If the tool throws an error while it runs, return the error message in a `tool_result` with `"is_error": true`:

```json
{
  "role": "user",
  "content": [
    {
      "type": "tool_result",
      "tool_use_id": "toolu_01A09q90qw90lq917835lq9",
      "content": "ConnectionError: the weather service API is not available (HTTP 500)",
      "is_error": true
    }
  ]
}
```
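
A minimal sketch that turns an exception into such a result. The `run_tool` helper, the failing `get_weather` stub, and the `ExceptionName: message` format are assumptions:

```python
def run_tool(tool, block: dict) -> dict:
    """Hypothetical helper: run a tool and wrap its output or error in a tool_result."""
    result = {"type": "tool_result", "tool_use_id": block["id"]}
    try:
        result["content"] = tool(**block["input"])
    except Exception as exc:  # Report any failure to Claude instead of crashing.
        result["content"] = f"{type(exc).__name__}: {exc}"
        result["is_error"] = True
    return result


def get_weather(location: str) -> str:
    """Hypothetical stub that always fails."""
    raise ConnectionError("the weather service API is not available (HTTP 500)")


block = {
    "id": "toolu_01A09q90qw90lq917835lq9",
    "name": "get_weather",
    "input": {"location": "San Francisco, CA"},
}
result = run_tool(get_weather, block)
print(result["content"])
# ConnectionError: the weather service API is not available (HTTP 500)
```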

### Invalid tool call

If your code finds an invalid tool call (for example, one missing a required parameter), return a `tool_result` that states the error, with `"is_error": true`. Claude can then try the call again with corrections.
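
A minimal sketch that checks only for missing required parameters, not the full schema. The `check_call` helper, the schema, the ID, and the error wording are hypothetical:

```python
def check_call(block: dict, input_schema: dict):
    """Hypothetical helper: return an error tool_result, or None if nothing is missing."""
    missing = [
        name for name in input_schema.get("required", []) if name not in block["input"]
    ]
    if not missing:
        return None
    # Name the missing parameters so that Claude can correct the call.
    return {
        "type": "tool_result",
        "tool_use_id": block["id"],
        "content": "Missing required parameter: " + ", ".join(missing),
        "is_error": True,
    }


# Hypothetical schema and a call that leaves out its required parameter.
schema = {
    "type": "object",
    "properties": {"location": {"type": "string"}},
    "required": ["location"],
}
error = check_call({"id": "toolu_a", "name": "get_weather", "input": {}}, schema)
print(error["content"])  # Missing required parameter: location
```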

An invalid call usually means that Claude didn’t have enough information to use the tool. During development, give your tool definitions more detailed `description` values. To make each completed call match the tool’s `input_schema`, turn on [strict tool use](https://platform.claude.com/docs/en/agents-and-tools/tool-use/strict-tool-use) with `"strict": true` in the tool definition.
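
A sketch of a tool definition that applies both suggestions. The description text and the schema are illustrative assumptions, so check the strict tool use guide for the schema features it supports:

```python
# Hypothetical definition for the get_weather tool.
weather_tool = {
    "name": "get_weather",
    # A detailed description tells Claude when to call the tool and what to pass.
    "description": (
        "Get the current temperature for one city. "
        "Use it when the user asks about current weather."
    ),
    "strict": True,  # Completed calls match input_schema.
    "input_schema": {
        "type": "object",
        "properties": {
            "location": {
                "type": "string",
                "description": "City and state, for example San Francisco, CA",
            }
        },
        "required": ["location"],
        "additionalProperties": False,
    },
}
```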

## Streaming messages

To stream the response incrementally as server-sent events (SSE), set `"stream": true` when you create a message.

### Streaming with SDKs

<CodeGroup exclude="shell:cURL, typescript, csharp, go, java, php, ruby">
  ```bash CLI
  ant messages create --stream \
    --model claude-opus-5-6 \
    --max-tokens 1024 \
    --message '{role: user, content: "Hello"}'
  ```

  ```python Python
  import anthropic

  client = anthropic.Anthropic()

  with client.messages.stream(
      max_tokens=1024,
      messages=[{"role": "user", "content": "Hello"}],
      model="claude-opus-5-6",
  ) as stream:
      for text in stream.text_stream:
          print(text, end="", flush=True)
  ```
</CodeGroup>

### Event types

Each server-sent event includes a named event type and associated JSON data. Each stream uses the following event flow:

1. `message_start`: contains a `Message` object with empty `content`.
2. A series of content blocks, each with `content_block_start`, one or more `content_block_delta` events, and `content_block_stop`.
3. One or more `message_delta` events, indicating top-level changes to the final `Message` object.
4. A final `message_stop` event.

**Warning:** The token counts in the `usage` field of `message_delta` events are *cumulative*. Use the latest value instead of adding the values together.
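
The event flow can be sketched as a loop that rebuilds the final `Message`. This sketch assumes parsed event dictionaries, blocks that start in `index` order, and text deltas only. The `build_message` helper and the token counts are hypothetical:

```python
import copy


def build_message(events: list) -> dict:
    """Hypothetical helper: rebuild a Message from events (text deltas only)."""
    message = None
    for event in events:
        kind = event["type"]
        if kind == "message_start":
            message = copy.deepcopy(event["message"])
        elif kind == "content_block_start":
            # Assumption: blocks start in index order.
            message["content"].append(dict(event["content_block"]))
        elif kind == "content_block_delta" and event["delta"]["type"] == "text_delta":
            message["content"][event["index"]]["text"] += event["delta"]["text"]
        elif kind == "message_delta":
            message.update(event["delta"])
            # Counts are cumulative, so overwrite them instead of adding.
            message["usage"].update(event.get("usage", {}))
    return message


# Hypothetical events with two message_delta updates.
events = [
    {"type": "message_start", "message": {
        "content": [], "stop_reason": None,
        "usage": {"input_tokens": 25, "output_tokens": 1}}},
    {"type": "content_block_start", "index": 0,
     "content_block": {"type": "text", "text": ""}},
    {"type": "content_block_delta", "index": 0,
     "delta": {"type": "text_delta", "text": "Hello"}},
    {"type": "content_block_stop", "index": 0},
    {"type": "message_delta", "delta": {}, "usage": {"output_tokens": 9}},
    {"type": "message_delta", "delta": {"stop_reason": "end_turn"},
     "usage": {"output_tokens": 15}},
    {"type": "message_stop"},
]
message = build_message(events)
print(message["usage"]["output_tokens"])  # 15
```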

### Content block delta types

#### Text delta

```json
{
  "type": "content_block_delta",
  "index": 0,
  "delta": { "type": "text_delta", "text": "Hello frien" }
}
```

#### Input JSON delta

For `tool_use` content blocks, deltas are *partial JSON strings*. Join a block’s fragments and parse them after its `content_block_stop` event:

```json
{
  "type": "content_block_delta",
  "index": 1,
  "delta": { "type": "input_json_delta", "partial_json": "{\"location\": \"San Fra" }
}
```
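
A single fragment usually isn’t valid JSON. A minimal sketch that buffers fragments by block `index` and parses them when the block stops, assuming parsed event dictionaries. The `collect_tool_inputs` helper and the second fragment are hypothetical:

```python
import json
from collections import defaultdict


def collect_tool_inputs(events: list) -> dict:
    """Hypothetical helper: map each tool_use block index to its parsed input."""
    buffers = defaultdict(list)
    inputs = {}
    for event in events:
        kind = event["type"]
        if kind == "content_block_delta" and event["delta"]["type"] == "input_json_delta":
            buffers[event["index"]].append(event["delta"]["partial_json"])
        elif kind == "content_block_stop" and event["index"] in buffers:
            raw = "".join(buffers.pop(event["index"]))
            # Assumption: an empty buffer means an empty input object.
            inputs[event["index"]] = json.loads(raw) if raw else {}
    return inputs


events = [
    {"type": "content_block_delta", "index": 1,
     "delta": {"type": "input_json_delta", "partial_json": '{"location": "San Fra'}},
    {"type": "content_block_delta", "index": 1,  # Hypothetical second fragment.
     "delta": {"type": "input_json_delta", "partial_json": 'ncisco, CA"}'}},
    {"type": "content_block_stop", "index": 1},
]
print(collect_tool_inputs(events))  # {1: {'location': 'San Francisco, CA'}}
```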

#### Thinking delta

With `display: "summarized"`, `thinking_delta` events carry a summary of the thinking, as in the following example. With `display: "omitted"`, each `thinking` block streams one or more of these events, all with an empty `thinking` string.

```json
{
  "type": "content_block_delta",
  "index": 0,
  "delta": {
    "type": "thinking_delta",
    "thinking": "Let me solve this step by step..."
  }
}
```

With either `display` value, the block’s last delta is a `signature_delta`. Keep its `signature` with the block.
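
A minimal sketch that rebuilds one `thinking` block from its deltas and keeps the signature with it. The `build_thinking_block` helper and the signature value are hypothetical:

```python
def build_thinking_block(deltas: list) -> dict:
    """Hypothetical helper: combine the deltas of one thinking block."""
    block = {"type": "thinking", "thinking": "", "signature": ""}
    for delta in deltas:
        if delta["type"] == "thinking_delta":
            block["thinking"] += delta["thinking"]  # Empty with display: "omitted".
        elif delta["type"] == "signature_delta":
            block["signature"] = delta["signature"]  # The block's last delta.
    return block


deltas = [
    {"type": "thinking_delta", "thinking": "Let me solve this "},
    {"type": "thinking_delta", "thinking": "step by step..."},
    {"type": "signature_delta", "signature": "placeholder"},  # Hypothetical value.
]
block = build_thinking_block(deltas)
print(block["thinking"])  # Let me solve this step by step...
```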

On Claude Opus 5.6 and Claude Sonnet 5.6, [summaries don’t stream](https://platform.claude.com/docs/en/build-with-claude/thinking/reference/blocks#summaries-that-dont-stream) while Claude thinks. A block’s summary, if it gets one, arrives after its thinking ends. Until then, count empty `thinking_delta` events as progress so that your client doesn’t time out.
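
One way to do this is an idle timer that resets on every event, whether or not the event carries text. The `IdleTimer` class, the 30-second timeout, and the fake clock are assumptions for illustration:

```python
import time


class IdleTimer:
    """Hypothetical timer that tracks the time since the last stream event."""

    def __init__(self, timeout: float, clock=time.monotonic):
        self.timeout = timeout
        self.clock = clock
        self.last_event = clock()

    def record(self, event: dict) -> None:
        # Every event counts as progress, including an empty thinking_delta.
        self.last_event = self.clock()

    def expired(self) -> bool:
        return self.clock() - self.last_event > self.timeout


now = [0.0]  # Fake clock, in seconds, so the example runs instantly.
timer = IdleTimer(timeout=30.0, clock=lambda: now[0])

now[0] = 25.0
timer.record({"type": "content_block_delta", "index": 0,
              "delta": {"type": "thinking_delta", "thinking": ""}})

now[0] = 50.0  # 50 seconds in, but only 25 seconds since the last event.
print(timer.expired())  # False
```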

### Example event stream

The following events stream a short text response:

```sse
event: message_start
data: {"type": "message_start", "message": {"id": "msg_1nZdL29xx5MUA1yADyHTEsnR8uuvGzszyY", "type": "message", "role": "assistant", "content": [], "model": "claude-opus-5-6", "stop_reason": null, "stop_sequence": null, "usage": {"input_tokens": 25, "output_tokens": 1}}}

event: content_block_start
data: {"type": "content_block_start", "index": 0, "content_block": {"type": "text", "text": ""}}

event: content_block_delta
data: {"type": "content_block_delta", "index": 0, "delta": {"type": "text_delta", "text": "Hello"}}

event: content_block_delta
data: {"type": "content_block_delta", "index": 0, "delta": {"type": "text_delta", "text": "!"}}

event: content_block_stop
data: {"type": "content_block_stop", "index": 0}

event: message_delta
data: {"type": "message_delta", "delta": {"stop_reason": "end_turn", "stop_sequence": null}, "usage": {"output_tokens": 15}}

event: message_stop
data: {"type": "message_stop"}
```
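
If you read the stream without an SDK, you parse these lines yourself. A minimal sketch that handles only `event:` and `data:` lines, run on a shortened copy of the stream. The `parse_sse` helper is hypothetical and isn’t a full SSE parser:

```python
import json


def parse_sse(lines):
    """Hypothetical helper: yield (event name, parsed data) pairs from SSE lines."""
    name, data = None, []
    for line in lines:
        if line.startswith("event:"):
            name = line[len("event:"):].strip()
        elif line.startswith("data:"):
            data.append(line[len("data:"):].strip())
        elif not line.strip() and data:
            # A blank line ends the current event.
            yield name, json.loads("\n".join(data))
            name, data = None, []
    if data:  # Emit a final event that has no trailing blank line.
        yield name, json.loads("\n".join(data))


stream = """\
event: content_block_delta
data: {"type": "content_block_delta", "index": 0, "delta": {"type": "text_delta", "text": "Hello"}}

event: content_block_delta
data: {"type": "content_block_delta", "index": 0, "delta": {"type": "text_delta", "text": "!"}}

event: message_stop
data: {"type": "message_stop"}
"""

events = list(parse_sse(stream.splitlines()))
text = "".join(
    data["delta"]["text"]
    for name, data in events
    if name == "content_block_delta" and data["delta"]["type"] == "text_delta"
)
print(text)  # Hello!
```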